# Let Claude call tools in your MCP App
Source: https://claude.com/docs/connectors/building/mcp-apps/app-tools

Register tools in your MCP App so that Claude can change what's on screen. Test a tool and fix SDK errors.

With an app tool, Claude can change what your [MCP App](/docs/connectors/building/mcp-apps/getting-started) shows while a user has it open. For example, in a shopping list app, a user asks Claude to add milk, and milk appears in the list on screen.

This page is for developers whose MCP App already renders in Claude. App tools aren't available in every organization or conversation, so [check whether your organization has access](#check-whether-your-organization-has-access-to-app-tools).

> [!NOTE]
>
> If you don't have an MCP App yet, start with [Add an interactive UI to your MCP server](/docs/connectors/building/mcp-apps/quickstart).

## Register an app tool in a view

A view is one rendered instance of your app's UI in Claude.

To give Claude an action in your app, register a tool in the view's script, either with a schema library or with your own JSON Schema:

* **[With a schema library](#register-with-app-registertool-and-a-schema-library)**: call `app.registerTool`
* **[With your own JSON Schema](#register-with-handlers-and-your-own-json-schema)**: set the `onlisttools` and `oncalltool` handlers

Call `app.registerTool` before the script calls `app.connect()`, so that the view declares the `tools` capability when it connects.

The [MCP Apps SDK](https://modelcontextprotocol.github.io/ext-apps/api/index.html) has two functions with similar names. Use the one that runs in the view:

* **[`registerAppTool`](https://modelcontextprotocol.github.io/ext-apps/api/functions/server-helpers.registerAppTool.html)**: call it on your server to register the tool that opens the view
* **[`app.registerTool`](https://modelcontextprotocol.github.io/ext-apps/api/classes/app.App.html#registertool)**: call it in the view to register an app tool

The two samples in this section do the same thing. Each is the script for a view that shows a shopping list, and each registers one tool, `add_item`, which adds an item to that list.

To run either sample, add `<ul id="items"></ul>` to the view's HTML.

### Register with `app.registerTool` and a schema library

Use this option to describe each tool's input with a schema library, so that you don't write JSON Schema yourself. Call `app.registerTool` once for each tool. This option has these requirements:

* **Schema library**: for the input schema, pass a schema object from a library that implements [Standard Schema](https://standardschema.dev/) with JSON Schema output, such as zod 4.2 or later
* **SDK version**: `app.registerTool` requires `@modelcontextprotocol/ext-apps` 1.7.0 or later
* **Bundler**: the sample imports both packages by name, which a browser can't resolve, so bundle the view's script. If your view loads the SDK from a CDN, as in the [quickstart](/docs/connectors/building/mcp-apps/quickstart#add-the-ui-to-the-tool), [register with handlers](#register-with-handlers-and-your-own-json-schema).

This sample registers `add_item` and writes its input schema with zod:

```ts theme={null}
import { App } from "@modelcontextprotocol/ext-apps";
import { z } from "zod";

const app = new App({ name: "Shopping list", version: "1.0.0" });

// Register before connect() so that the view declares the tools capability.
app.registerTool(
  "add_item",
  {
    title: "Add item", // Shown to the user in the approval prompt
    description: "Add an item to the shopping list that is open in this view.",
    inputSchema: z.object({ name: z.string().describe("The item to add") })
  },
  async ({ name }) => {
    // Change this view's list, then tell Claude in a text block what happened.
    const item = document.createElement("li");
    item.textContent = name;
    document.querySelector("#items")?.append(item);
    return { content: [{ type: "text", text: "Added " + name + "." }] };
  }
);

await app.connect();
```

### Register with handlers and your own JSON Schema

Use this option to write each tool's JSON Schema yourself. Write these pieces:

* **`onlisttools`**: return the tool definitions
* **`oncalltool`**: run each call. Check the arguments, because the handlers don't validate them.
* **`App` constructor**: pass `{ tools: { listChanged: true } }` as the second argument

This sample registers `add_item` with the two handlers:

```ts theme={null}
import { App } from "@modelcontextprotocol/ext-apps";

// Declare the tools capability, which the handlers require.
const app = new App(
  { name: "Shopping list", version: "1.0.0" },
  { tools: { listChanged: true } }
);

// Return the definition of every tool in this view.
app.onlisttools = async () => ({
  tools: [
    {
      name: "add_item",
      title: "Add item",
      description: "Add an item to the shopping list that is open in this view.",
      inputSchema: {
        type: "object",
        properties: { name: { type: "string", description: "The item to add" } },
        required: ["name"]
      }
    }
  ]
});

app.oncalltool = async ({ name, arguments: args }) => {
  // The handlers don't validate arguments, so check the tool name and input here.
  if (name !== "add_item" || typeof args?.name !== "string") {
    return {
      content: [
        { type: "text", text: "Nothing was added. Call add_item with the item's name as a string." }
      ]
    };
  }
  // Change this view's list, then tell Claude in a text block what happened.
  const item = document.createElement("li");
  item.textContent = args.name;
  document.querySelector("#items")?.append(item);
  return { content: [{ type: "text", text: "Added " + args.name + "." }] };
};

await app.connect();
```

In a view that loads the SDK from a CDN, keep [the CDN import from the quickstart](/docs/connectors/building/mcp-apps/quickstart#add-the-ui-to-the-tool) instead of the import line in this sample.

## Test an app tool in Claude

To confirm that Claude can find and call your tool, test it in Claude on the web. For `add_item` from the [shopping list samples](#register-an-app-tool-in-a-view), follow these steps:

1. [Add your server to Claude as a custom connector](/docs/connectors/building/testing#test-in-claude-as-a-custom-connector)
2. Start a new conversation with the [unified Claude experience](https://support.claude.com/en/articles/16761823-claude-cowork-and-chat-are-one-claude), which combines chat and Cowork. If the message box offers a choice of **Chat** or **Cowork**, your account doesn't have the unified experience.
3. Change the permission setting in the message box to **Manual**
4. Ask Claude to open the app, and name your connector in the message
5. In a second message, ask for a change, such as adding milk to the list

Claude asks you to approve the **Add item** tool, and after you allow it, milk appears in the view.

### Check whether your organization has access to app tools

The account that you test with may not have app tools. To check your access, follow these steps:

1. [Test a tool in Claude](#test-an-app-tool-in-claude)
2. If Claude doesn't ask you to approve the tool and doesn't run it, rule out the causes under [Claude finds no tools in the view](#claude-finds-no-tools-in-the-view)
3. If none of those causes applies, your organization may not have access. Keep your app working without app tools.

In an organization without app tools, the rest of the view continues to work.

## Update app tools while a view is open

You can enable, disable, update, remove, or add tools while a view is open. For example, disable an editing tool while no document is open.

* **With `app.registerTool`**: keep the handle that the function returns. Call `enable()`, `disable()`, `update()`, or `remove()` on that handle.
* **To add a tool after `connect()`**: call `app.registerTool` again. This works only if the view already declared the `tools` capability when it connected.
* **With the `onlisttools` handler**: call `app.sendToolListChanged()` when the list that the handler returns changes. `app.sendToolListChanged` requires `@modelcontextprotocol/ext-apps` 1.7.0 or later.
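The following is a minimal sketch of both options for an editing tool that is available only while a document is open. `ToolHandle`, `syncEditingTool`, `createToolList`, and the `replace_text` tool are hypothetical names, and `ToolHandle` stands in for the handle that `app.registerTool` returns.

```ts theme={null}
// Assumption: a stand-in for the two handle methods that this sketch uses.
interface ToolHandle {
  enable(): void;
  disable(): void;
}

// Hypothetical helper for app.registerTool: toggle the tool through its handle.
function syncEditingTool(handle: ToolHandle, documentOpen: boolean): void {
  if (documentOpen) handle.enable();
  else handle.disable();
}

// Hypothetical helper for onlisttools: build the list from the view's state.
function createToolList(notify: () => unknown) {
  let documentOpen = false;

  // Hypothetical editing tool.
  const editTool = {
    name: "replace_text",
    title: "Replace text",
    description: "Replace the text of the document that is open in this view.",
    inputSchema: {
      type: "object" as const,
      properties: { text: { type: "string" } },
      required: ["text"]
    }
  };

  return {
    list: () => ({ tools: documentOpen ? [editTool] : [] }),
    setDocumentOpen(next: boolean): void {
      if (next === documentOpen) return; // The list is unchanged, so send nothing.
      documentOpen = next;
      notify();
    }
  };
}
```

In a view that uses the handlers, you could pass `() => app.sendToolListChanged()` to `createToolList` and return the result of `list()` from `onlisttools`.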

## Design app tools

A conversation can hold two views of your app, and each of Claude's calls reaches only one of them. Write each tool to change only its own view's state.

### Approval before an app tool runs

Claude asks the user to approve an app tool before the tool runs, unless the user's saved choice, such as **Always allow**, already applies to the call.

* **What the prompt names**: the connector and the tool's `title`. If you set no `title`, the user sees the `name`.
* **What else the user can read**: the values that Claude is sending, your `description`, and the tool's inputs
* **If the user declines**: the tool isn't called, and Claude receives an error result that says so
* **Always allow**: the prompt can offer this option. If the user chooses it, Claude can run that tool on later calls without asking.

When your view calls your own server's tools with `app.callServerTool`, the user doesn't see the prompt.

### Keep each app tool definition constant

When a user saves a choice on the approval prompt, such as **Always allow**, the choice applies to the tool as you defined it at that time. Claude can ask for approval again after changes such as these:

* A change to the tool's name, title, description, or input schema
* A change to the server tool that opens the view

Put a value that changes, such as the name of the open file, in the tool's results instead of in its definition.
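For example, suppose that the shopping list has a name that the user can change. This minimal sketch keeps that name out of the definition and reports it in each result. The list name, `addItemTool`, and `addItemResult` are assumptions for illustration.

```ts theme={null}
// Hypothetical constant: the definition contains no values that vary.
const addItemTool = {
  name: "add_item",
  title: "Add item",
  description: "Add an item to the shopping list that is open in this view.",
  inputSchema: {
    type: "object" as const,
    properties: { name: { type: "string", description: "The item to add" } },
    required: ["name"]
  }
};

// Hypothetical helper: the current list name goes in the result text.
function addItemResult(item: string, listName: string) {
  const text = "Added " + item + " to " + listName + ".";
  return { content: [{ type: "text" as const, text }] };
}

console.log(addItemResult("milk", "Groceries").content[0].text);
// Added milk to Groceries.
```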

### Write a complete first line for each tool description

Write the first line so that Claude can understand it without the rest of the description. When Claude lists a view's tools, it receives each tool's name and the first line of its description, up to 200 characters. Claude receives the rest of the description when it looks up that tool.
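To preview roughly what Claude receives in the list, you could use a check like this one. `listedSummary` and the second line of the description are hypothetical, and the sketch assumes that the first line ends at `\n` and that characters are counted as JavaScript string length.

```ts theme={null}
// Hypothetical helper: approximate the part of a description that Claude lists.
// Assumption: lines split on "\n", and the 200 limit counts string length.
function listedSummary(description: string): string {
  return description.split("\n")[0].slice(0, 200);
}

// The first line is a complete sentence. Details follow on later lines.
const addItemDescription = [
  "Add an item to the shopping list that is open in this view.",
  "Call the tool once for each item." // Hypothetical detail
].join("\n");

console.log(listedSummary(addItemDescription));
// Add an item to the shopping list that is open in this view.
```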

### Return text from app tools

Put what Claude needs in a `text` block, because Claude reads the `text` blocks in a result's `content`.

* **`structuredContent`**: Claude reads it, as JSON, only when it receives no text at all from `content`
* **Other block types**: if you return a block of another type, such as an image, Claude receives text for that block too, so it doesn't read the result's `structuredContent`
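As a minimal sketch, a tool that reports the shopping list could state every item in the text block instead of relying on `structuredContent`. `listResult` and the wording of the text are assumptions for illustration.

```ts theme={null}
// Hypothetical helper: build a result that reports the list's contents.
function listResult(items: string[]) {
  const text =
    items.length === 0 ? "The list is empty." : "The list has: " + items.join(", ") + ".";
  return {
    // Claude reads this block, so it names every item.
    content: [{ type: "text" as const, text }],
    // Claude doesn't read this field here, because content includes text.
    structuredContent: { items }
  };
}

console.log(listResult(["milk", "eggs"]).content[0].text);
// The list has: milk, eggs.
```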

### Report a failure from an app tool

To report a failure, return `isError: true` or throw an error. Claude receives an error result, which might not contain your message.

When Claude can recover, for example by changing an input, return a normal result that says what to change.
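This minimal sketch shows both cases for `add_item`. `ToolResult`, `addItem`, and the `save` callback are hypothetical, and the sketch assumes that `save` throws when it fails.

```ts theme={null}
// Assumption: a simplified stand-in for a tool result.
type ToolResult = { content: { type: "text"; text: string }[]; isError?: boolean };

// Hypothetical tool body. The save callback is assumed to throw on failure.
function addItem(items: string[], input: unknown, save: (next: string[]) => void): ToolResult {
  // Claude can fix this input, so return a normal result that says what to change.
  if (typeof input !== "string" || input.trim() === "") {
    return {
      content: [{ type: "text", text: "Nothing was added. Pass the item's name as a non-empty string." }]
    };
  }

  try {
    save([...items, input]);
  } catch {
    // A different input wouldn't help, so report an error. Claude might not see this text.
    return { content: [{ type: "text", text: "The list couldn't be saved." }], isError: true };
  }

  items.push(input);
  return { content: [{ type: "text", text: "Added " + input + "." }] };
}
```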

## Limits on app tools

| What is limited | Limit | If you exceed the limit |
| - | - | - |
| Tools in one view | 64 | Claude can't use any of the view's tools |
| All of a view's tool definitions together | 1 MiB as JSON | Claude can't use any of the view's tools |
| Tool name | Letters, digits, `.`, `_`, and `-`. Up to 128 characters. Unique in the view. | Claude doesn't receive the tool |
| Input schema type | Every tool has `type: "object"` at the root of its `inputSchema` | Claude can't use any of the view's tools |
| Input schema size | Up to 64 KiB as JSON, nested up to 32 levels | Claude receives an empty object schema for the tool, and the user doesn't see **Always allow** in the prompt |
| Time to respond | 45 seconds, not counting the user's approval | Claude receives an error result that says the view didn't respond and the action might have happened |
| Result text | 100,000 characters | Claude receives the first 100,000 characters of text and a line that says the rest was removed. If `structuredContent` is longer than the limit, Claude might receive none of it. |
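To catch a problem with your definitions before you test in Claude, you could check them against the first five limits in the table. This is a sketch with hypothetical helper names. It assumes that sizes are UTF-8 bytes, that letters and digits are ASCII, and that each nested object or array counts as one level, so its counts can differ from Claude's.

```ts theme={null}
// Assumption: a simplified stand-in for a tool definition.
type ToolDefinition = { name: string; inputSchema: Record<string, unknown> };

// Assumption: size is the UTF-8 byte length of the JSON.
const jsonBytes = (value: unknown): number =>
  new TextEncoder().encode(JSON.stringify(value)).length;

// Assumption: each object or array adds one level.
function nestingDepth(value: unknown): number {
  if (typeof value !== "object" || value === null) return 0;
  return 1 + Math.max(0, ...Object.values(value).map((child) => nestingDepth(child)));
}

// Hypothetical helper: return one message for each limit that the tools break.
function findLimitProblems(tools: ToolDefinition[]): string[] {
  const problems: string[] = [];
  if (tools.length > 64) problems.push("More than 64 tools");
  if (jsonBytes(tools) > 1024 * 1024) problems.push("Definitions exceed 1 MiB");

  const seen = new Set<string>();
  for (const tool of tools) {
    // Assumption: letters and digits means ASCII.
    if (!/^[A-Za-z0-9._-]{1,128}$/.test(tool.name)) problems.push(tool.name + ": invalid name");
    if (seen.has(tool.name)) problems.push(tool.name + ": duplicate name");
    seen.add(tool.name);

    if (tool.inputSchema.type !== "object") problems.push(tool.name + ": root type isn't object");
    if (jsonBytes(tool.inputSchema) > 64 * 1024) problems.push(tool.name + ": schema exceeds 64 KiB");
    if (nestingDepth(tool.inputSchema) > 32) problems.push(tool.name + ": schema exceeds 32 levels");
  }
  return problems;
}
```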

For work that can take longer than the time limit, start the work and return immediately. Register a second tool that reports the outcome.
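A minimal sketch of this pattern follows. `startJob` and `getJobStatus` are hypothetical bodies for the two tools, and the `get_job_status` tool name is an assumption.

```ts theme={null}
// Hypothetical state for each piece of long work.
type JobState = { done: false } | { done: true; message: string };

const jobs = new Map<string, JobState>();
let nextJobId = 1;

const textResult = (text: string) => ({ content: [{ type: "text" as const, text }] });

// Hypothetical first tool: start the work and return without waiting for it.
function startJob(work: () => Promise<string>) {
  const id = String(nextJobId++);
  jobs.set(id, { done: false });
  Promise.resolve()
    .then(work)
    .then(
      (message) => jobs.set(id, { done: true, message }),
      () => jobs.set(id, { done: true, message: "The job failed." })
    );
  return textResult("Started job " + id + ". Call get_job_status with this ID for the outcome.");
}

// Hypothetical second tool: report the outcome, or say that the work continues.
function getJobStatus(id: string) {
  const job = jobs.get(id);
  if (!job) return textResult("No job has the ID " + id + ".");
  return textResult(job.done ? job.message : "Job " + id + " is still running.");
}
```

The sketch keeps jobs in the view's memory, so they are lost if the view loads again. Track the work on your server if the outcome must last.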

## Views that Claude can reach

If Claude doesn't call your view's tools, check the view's connector, where you test, and whether the view is loaded:

* **Remote connector**: the view must come from a remote connector. Claude doesn't call the tools of a view from a local server, such as one in the Claude Desktop configuration file.
* **Where to test**: test on the web, in a conversation with the [unified Claude experience](#test-an-app-tool-in-claude).
  * On Team and Enterprise plans, an Owner or Primary Owner controls the unified experience with the **Chat and Cowork unified** setting in [**Organization settings > Capabilities**](https://claude.ai/admin-settings/capabilities).
* **Loaded view**: if the view isn't loaded in the Claude page that the user has open, Claude's call isn't sent. Claude receives an error result that says so.
  * When a view loads again, it starts from your HTML, so store on your server anything that you need to keep.
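To keep the shopping list when the view loads again, you could save it and restore it through your own server's tools. In this minimal sketch, the `get_list` and `save_list` server tools are hypothetical, and `ServerToolCall` is an assumed, simplified shape for `app.callServerTool`.

```ts theme={null}
// Assumption: a simplified stand-in for app.callServerTool.
type ServerToolCall = (params: {
  name: string;
  arguments: Record<string, unknown>;
}) => Promise<{ structuredContent?: Record<string, unknown> }>;

// Hypothetical server tool save_list: store the list after each change.
async function saveItems(call: ServerToolCall, items: string[]): Promise<void> {
  await call({ name: "save_list", arguments: { items } });
}

// Hypothetical server tool get_list: read the stored list when the view loads.
async function loadItems(call: ServerToolCall): Promise<string[]> {
  const result = await call({ name: "get_list", arguments: {} });
  const items = result.structuredContent?.items;
  // Fall back to an empty list, and drop any value that isn't a string.
  return Array.isArray(items)
    ? items.filter((item): item is string => typeof item === "string")
    : [];
}
```

In the view, you could call `loadItems` after `app.connect()` and call `saveItems` from `add_item`, passing `(params) => app.callServerTool(params)` to each.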

## Troubleshoot app tools

To see the messages between your view and Claude, [open developer tools](/docs/connectors/building/mcp-apps/troubleshooting#open-developer-tools). The SDK logs these protocol messages with `console.debug`, so in Chrome you see them at the **Verbose** level.

### Claude finds no tools in the view

The view renders and throws no exception, but Claude doesn't use a tool that you registered. Check for each of these causes:

* **You asked for the change in the message that opened the app**: when the first view opens in a conversation, Claude receives its tools with your next message. Ask Claude to open the app, and name your connector in the message. Then ask for the change in a second message.
* **You passed an `inputSchema` that isn't a schema object**:
  * **Cause**: `app.registerTool` can't convert a plain object, such as JSON Schema or the `{ name: z.string() }` shape that server tools take.
  * **Effect**: the view responds to `tools/list` with an error, and Claude can't see the view's other tools either.
  * **Fix**: pass a schema object from your schema library, or use [the `onlisttools` and `oncalltool` handlers](#register-with-handlers-and-your-own-json-schema).
* **The view exceeds a limit, or Claude can't reach it**: check the [limits on app tools](#limits-on-app-tools) and the [views that Claude can reach](#views-that-claude-can-reach)
* **Your organization or conversation doesn't have app tools**: [check whether your organization has access](#check-whether-your-organization-has-access-to-app-tools)

### `app.registerTool is not a function`

The installed `@modelcontextprotocol/ext-apps` package is older than 1.7.0. Upgrade the package, or use [the `onlisttools` and `oncalltool` handlers](#register-with-handlers-and-your-own-json-schema).

### `Client does not support tool capability`

On an `App` that declared no `tools` capability, the SDK throws this error when you:

* Call `app.registerTool` for the first time after `connect()`
* Set `onlisttools` or `oncalltool`

The full message ends with `(required for tools/call)` or `(required for tools/list)`.

To fix the error in either case, pass `{ tools: { listChanged: true } }` as the second argument to the `App` constructor. If you use `app.registerTool`, you can instead register the first tool before `connect()`.

### `Schema (vendor: zod) does not implement Standard JSON Schema (~standard.jsonSchema)`

* **Cause**: with `@modelcontextprotocol/ext-apps` 2.x, the view responds to `tools/list` with this error when the schema comes from zod 4.1 or earlier
* **Where it appears**: in the view's console at the **Verbose** level, in a line that starts with `Sending message`
* **Fix**: upgrade zod to 4.2 or later
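To check a schema before you register it, you could look for the `~standard.jsonSchema` property that the error names. `describeSchema` is a hypothetical helper, not part of the SDK, and the sketch assumes that the presence of these properties is enough for a first diagnosis.

```ts theme={null}
// Assumption: only the properties that this check reads.
type MaybeStandardSchema = { "~standard"?: { jsonSchema?: unknown } } | null | undefined;

// Hypothetical helper: report which property a schema is missing, if any.
function describeSchema(schema: unknown): string {
  const standard = (schema as MaybeStandardSchema)?.["~standard"];
  if (!standard) return "Not a schema object"; // For example, plain JSON Schema
  if (!standard.jsonSchema) return "No JSON Schema output"; // For example, an older zod
  return "OK";
}

console.log(describeSchema({ type: "object" }));
// Not a schema object
```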

## Next steps

* [Send messages to Claude from your MCP App](/docs/connectors/building/mcp-apps/send-messages): send Claude a request when the user acts in the view
* [Supersede older widget instances](/docs/connectors/building/mcp-apps/instance-supersession): keep one copy of the app active when Claude opens it more than once
* [Design guidelines](/docs/connectors/building/mcp-apps/design-guidelines#interaction-patterns): decide which interactions belong in the app and which in the conversation
* [Troubleshoot MCP Apps](/docs/connectors/building/mcp-apps/troubleshooting): fix an app that doesn't appear or loses its assets