# Design guidelines
Source: https://claude.com/docs/connectors/building/mcp-apps/design-guidelines

Design MCP Apps that feel native to Claude: display modes, mobile layout, visual style, interaction patterns, and the host's style variables.

MCP Apps are interactive interfaces that appear within Claude's conversational flow. These guidelines are for developers designing an MCP App's UI.

> [!NOTE]
>
> If you haven't built and connected an MCP App yet, see [Get started with MCP Apps](/docs/connectors/building/mcp-apps/getting-started).

Use the guidelines to [pick a display mode](#display-modes), [adapt to mobile](#mobile-guidelines), match Claude's [visual design](#visual-design) with the host's [style variables](#style-variables), and decide which [interactions](#interaction-patterns) belong in your app and which belong in chat.

> [!TIP]
>
> The [Figma UI kit](https://www.figma.com/community/file/1597641111449594397/mcp-apps-for-claude) has components and patterns to start from.

## Design for the conversation

Design your app as an extension of the conversation rather than a separate app that appears alongside it, so users can finish meaningful tasks without breaking flow. Four principles follow from that goal:

* **Conversational**: fit naturally into dialogue, and don't force users to learn new interaction patterns
* **Contextual**: use the arguments that Claude passes to your tool to inform what you display and when
* **Integrated**: inherit styling and conventions from the containing environment
* **Adaptive**: handle variable sizing, mobile viewports, and diverse accessibility needs gracefully

## Choose what to build as an MCP App

An MCP App works best for a task the user can finish inside the conversation. Good candidates include:

* Tasks that fit naturally into conversation, like data analysis, document review, or project coordination
* Communication and collaboration context, like message search results, conversation threads, or team member profiles
* Tasks with a clear start and end, like booking, ordering, or scheduling
* Information users can act on immediately
* Functionality that extends Claude's capabilities meaningfully

Avoid these patterns:

* Long-form or static content better suited for external viewing
* Complex multi-step workflows that exceed the display mode's scope
* Deep navigation such as drill-ins, breadcrumbs, or multiple views
* Nested scrolling, because inline cards should auto-fit content height
* Menus and popovers: dropdowns, context menus, and popover panels can get clipped by container boundaries or create z-index conflicts with the host UI, so prefer visible controls like segmented buttons, toggles, or inline options
* Chat inputs or conversational UI that replicate Claude's own features

## Display modes

> [!NOTE]
>
> The [side panel](#side-panel) isn't available in every organization or conversation. Where it isn't available, a fullscreen request from a click or key press in your app opens it full screen if Claude offers that mode. To check, see [Show your MCP App in the side panel or full screen](/docs/connectors/building/mcp-apps/display-modes).

An MCP App appears inline in the conversation as a card or a carousel, in a side panel beside the conversation, or full screen. Each placement suits different content and carries its own constraints. To declare and request display modes in code, see [Show your MCP App in the side panel or full screen](/docs/connectors/building/mcp-apps/display-modes).

### Inline card

An inline card is a compact component embedded directly in the conversation. Keep it focused. Use an inline card for:

* Status updates and confirmations
* Simple data displays or selections
* Brief summaries with optional expansion
* Quick actions that continue the conversation

![Inline card example showing a compact component](https://mintcdn.com/claude-ai/IPtAfld1XUBVOx8m/images/mcp-apps/inline-card-1.png?fit=max\&auto=format\&n=IPtAfld1XUBVOx8m\&q=85\&s=0c7825c89be73ad56d0a90e4c979401d)

![Inline card example showing a data display](https://mintcdn.com/claude-ai/IPtAfld1XUBVOx8m/images/mcp-apps/inline-card-2.png?fit=max\&auto=format\&n=IPtAfld1XUBVOx8m\&q=85\&s=344f114b1012838b4805b48d496201c0)

Inline cards have these constraints:

* Height auto-fits to content, with no nested scrolling
* At most 2 actions, placed at the bottom of the card
* At most 4-5 data points
* No drill-ins, breadcrumbs, or multiple views
* No menus or popovers, only visible controls
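
One way to stay inside these limits is to trim content before rendering it. The sketch below is a minimal example, assuming a hypothetical `CardContent` shape and `toInlineCard` helper.

```ts theme={null}
// Limits from the constraints above; 5 is the upper end of "4-5 data points".
const MAX_ACTIONS = 2;
const MAX_DATA_POINTS = 5;

// Hypothetical shape for what your app wants to show.
interface CardContent {
  dataPoints: string[];
  actions: string[];
}

// Hypothetical helper: trims content to what an inline card can hold.
function toInlineCard(content: CardContent): CardContent {
  return {
    dataPoints: content.dataPoints.slice(0, MAX_DATA_POINTS),
    actions: content.actions.slice(0, MAX_ACTIONS),
  };
}
```

Order both lists by importance so that trimming drops the least useful items first.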

On mobile, inline cards render full-width within the conversation. Make every tap target at least 44pt, and adapt content to narrower viewports without horizontal scrolling.

![Inline card mobile examples](https://mintcdn.com/claude-ai/sLZLADaApRAVEV6C/images/mcp-apps/inline-card-mobile.png?fit=max\&auto=format\&n=sLZLADaApRAVEV6C\&q=85\&s=3d2afa48da4f1d31cce9c0bb91a18807)

### Inline carousel

An inline carousel shows items side by side for browsing options. Users swipe or scroll horizontally to explore. Use an inline carousel for:

* Product listings or search results
* Location or venue options
* Media galleries
* Any set of comparable items

![Inline carousel example showing browsable items](https://mintcdn.com/claude-ai/IPtAfld1XUBVOx8m/images/mcp-apps/inline-carousel-1.png?fit=max\&auto=format\&n=IPtAfld1XUBVOx8m\&q=85\&s=ef6b5615726ad25708ebdedf586226ae)

Inline carousels have these constraints:

* 3-8 items for scannability
* Each card has an image, a title, up to 3 lines of metadata, and at most 1 optional call to action (CTA)
* Consistent card dimensions within a carousel
* Consistent visual hierarchy across cards

On mobile, carousel cards are optimized for horizontal swipe. Design for thumb reach by keeping primary actions in the lower portion of cards, and let the next card peek into view to signal that the row scrolls.

![Inline carousel mobile examples](https://mintcdn.com/claude-ai/sLZLADaApRAVEV6C/images/mcp-apps/inline-carousel-mobile.png?fit=max\&auto=format\&n=sLZLADaApRAVEV6C\&q=85\&s=2bf64edd4fdefe8a37188ca4f2f32f4e)

### Side panel

The side panel keeps your app open beside the conversation on web and desktop, so users can keep chatting while they watch the app update. Use the side panel for:

* Documents, boards, and maps that the user and Claude work on together
* Results the user refers to while they ask follow-up questions
* Editors and previews that change as the conversation goes on

The side panel has these constraints:

* By default, the panel opens at about half the width of the chat area, and users can resize it down to about 320px
* Your app reads the `fullscreen` display mode in the panel, as it does in full screen, so lay out by the container's size rather than by the mode
* Icon buttons at the top of the panel take users on to full screen or back to the conversation
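
Because the panel and full screen report the same mode, the container's width is the more useful signal. A minimal sketch, assuming a hypothetical 640px threshold and hypothetical `pickLayout` and `watchLayout` helpers built on the standard `ResizeObserver` API:

```ts theme={null}
type Layout = "stacked" | "split";

// Assumption: an illustrative threshold. Tune it to your content.
const SPLIT_MIN_WIDTH = 640;

// Hypothetical helper: chooses a layout from width alone, ignoring display mode.
function pickLayout(containerWidth: number): Layout {
  return containerWidth >= SPLIT_MIN_WIDTH ? "split" : "stacked";
}

// Hypothetical helper: keeps a data-layout attribute in sync with the root's width.
function watchLayout(root: HTMLElement): ResizeObserver {
  const observer = new ResizeObserver((entries) => {
    for (const entry of entries) {
      root.dataset.layout = pickLayout(entry.contentRect.width);
    }
  });
  observer.observe(root);
  return observer;
}
```

A panel resized down to 320px gets the stacked layout even though the mode reads `fullscreen`. If only styling changes between layouts, a CSS container query does the same job without script.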

### Full screen

Full screen mode gives complex interactions an immersive interface. The conversation composer can remain available, so users can keep talking to your app through Claude. Use full screen for:

* Data visualizations and dashboards
* Detailed analysis tools
* Document editing
* Content that benefits from focused attention
* Rich tasks requiring more space than inline allows

![Full screen mode example](https://mintcdn.com/claude-ai/IPtAfld1XUBVOx8m/images/mcp-apps/fullscreen-1.png?fit=max\&auto=format\&n=IPtAfld1XUBVOx8m\&q=85\&s=a4b491bb475bab8ed146c1bc953516ec)

![Full screen mode with data visualization](https://mintcdn.com/claude-ai/IPtAfld1XUBVOx8m/images/mcp-apps/fullscreen-2.png?fit=max\&auto=format\&n=IPtAfld1XUBVOx8m\&q=85\&s=8523c5ae46ab7492586044ff5fabea32)

Full screen mode has these constraints:

* Your app provides its own fullscreen button, and a close button appears in the native header bar
* Where the [side panel](#side-panel) is available, Claude also shows its own expand button above an inline app that supports `fullscreen` on web and desktop
* A fullscreen request from a click or key press in your app opens the side panel where there is one, and users go on to full screen from the panel
* The composer can stay visible, so design your UX to work with it
* No floating panels, so use collapsible sidebars, tabs, or pagination to disclose details

On mobile, your app fills the entire screen with the chat input and navigation bar overlaid on top, so keep critical UI within the safe area. Use the full viewport width, and support both portrait and landscape where it makes sense.

![Full screen mobile examples](https://mintcdn.com/claude-ai/sLZLADaApRAVEV6C/images/mcp-apps/fullscreen-mobile.png?fit=max\&auto=format\&n=sLZLADaApRAVEV6C\&q=85\&s=d2802346090fd1a7af6a1bdc1d7c3263)

## Mobile guidelines

MCP Apps on mobile follow the same principles as on web, but the constrained viewport and touch-based interaction require specific adaptations. On mobile, Claude renders apps in a native WebView, `WKWebView` on iOS and `WebView` on Android.

On Android, apps have no camera, microphone, or location access. On iOS, an app that requests the camera or the microphone in `_meta.ui.permissions` can use it after the user allows it. A view that Claude allows to embed a site [can't use either](/docs/connectors/building/mcp-apps/embedded-sites#device-features-in-views-that-embed-sites). Claude on mobile doesn't report these features in `app.getHostCapabilities()?.sandbox?.permissions`, so call the browser API, such as `getUserMedia()`, without checking that field, and handle a refusal.
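
The call-then-handle pattern might look like this sketch. The `requestMicrophone` helper and `CaptureResult` type are hypothetical, and the browser call is passed in as an argument so the fallback path is easy to test.

```ts theme={null}
// Hypothetical result type: either a stream or the reason there isn't one.
type CaptureResult<T> =
  | { ok: true; stream: T }
  | { ok: false; reason: string };

// Hypothetical helper: asks for the microphone without checking host capabilities.
async function requestMicrophone<T>(
  getUserMedia: (constraints: { audio: boolean }) => Promise<T>,
): Promise<CaptureResult<T>> {
  try {
    return { ok: true, stream: await getUserMedia({ audio: true }) };
  } catch (error) {
    // Covers a refusal (such as NotAllowedError) and a missing browser API.
    const reason = error instanceof Error ? error.name : "UnknownError";
    return { ok: false, reason };
  }
}
```

In the app, call `requestMicrophone((c) => navigator.mediaDevices.getUserMedia(c))` and show an alternative control when `ok` is `false`.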

### Host context for layout

The host passes layout hints to your app through `hostContext`. Apps always fill the container width, with no fixed breakpoints, so design responsively from 320px up to fullscreen using container queries and the `hostContext` CSS variables.

#### Safe areas

Render the interactive portion of your app inside the safe area. This keeps the mobile navigation bar and chat input from covering your controls, and it respects the chat screen's content margins. The user can't interact with anything rendered outside the safe area, such as a button under the mobile navigation bar.

Read `hostContext.safeAreaInsets.{top, right, bottom, left}`, which are pixel values, and apply them as padding on your root container, or as `scroll-padding` on scroll-snap containers so items come to rest inside the visible region. Safe areas aren't mobile-specific: on web and desktop the composer can overlay the bottom of an inline app, so avoid placing interactive controls flush against any edge.

![Safe area insets in full screen mode on web and mobile](https://mintcdn.com/claude-ai/sLZLADaApRAVEV6C/images/mcp-apps/safe-area-fullscreen.png?fit=max\&auto=format\&n=sLZLADaApRAVEV6C\&q=85\&s=d789bcbba50a3bff53d677478421de30)
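
A minimal sketch of turning the insets into root padding follows. The `safeAreaPadding` helper, the 8px extra gap, and the zero fallback for a host that sends no insets are assumptions for illustration.

```ts theme={null}
interface SafeAreaInsets {
  top: number;
  right: number;
  bottom: number;
  left: number;
}

// Assumption: treat missing insets as zero.
const NO_INSETS: SafeAreaInsets = { top: 0, right: 0, bottom: 0, left: 0 };

// Hypothetical helper: builds a CSS padding shorthand (top right bottom left).
// The extra gap keeps controls from sitting flush against any edge.
function safeAreaPadding(insets: SafeAreaInsets = NO_INSETS, gap = 8): string {
  const { top, right, bottom, left } = insets;
  return [top, right, bottom, left].map((px) => `${px + gap}px`).join(" ");
}

safeAreaPadding({ top: 44, right: 0, bottom: 34, left: 0 }); // "52px 8px 42px 8px"
```

Assign the result with `root.style.padding = safeAreaPadding(hostContext.safeAreaInsets)`, and assign it again whenever the insets change.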

#### Borderless inline content

Set `_meta.ui.prefersBorder` to `true` or `false` to control whether your content renders with a border. If you don't set it, content renders borderless on web and bordered on mobile.

In borderless mode your content runs edge-to-edge with no host padding, so you must honor `safeAreaInsets` yourself. In bordered mode, the card's built-in padding absorbs most of the insets. Borderless works well for carousels and other horizontally scrolling content that should bleed to the screen edges while in motion. Apply `safeAreaInsets.left` and `.right` as `scroll-padding-inline` on the scroll container so items at rest sit clear of the device edges but can scroll underneath them.

![Safe area insets for borderless inline apps on mobile](https://mintcdn.com/claude-ai/sLZLADaApRAVEV6C/images/mcp-apps/safe-area-borderless-mobile.png?fit=max\&auto=format\&n=sLZLADaApRAVEV6C\&q=85\&s=9936d8064beb2fc37e39b10ab1e727a9)
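
A sketch of the scroll container's styles for a borderless carousel is below. The `carouselStyle` helper is hypothetical, and the matching `padding-inline` is an added assumption that lets the first and last items rest inside the insets too.

```ts theme={null}
// Hypothetical helper: CSS properties for a horizontal scroll-snap container.
function carouselStyle(
  insets: { left: number; right: number },
  direction: "ltr" | "rtl" = "ltr",
): Record<string, string> {
  // Inline properties take start then end, so the sides swap in right-to-left text.
  const [start, end] =
    direction === "rtl"
      ? [insets.right, insets.left]
      : [insets.left, insets.right];
  const inline = `${start}px ${end}px`;

  return {
    display: "flex",
    "overflow-x": "auto",
    "scroll-snap-type": "x mandatory",
    // Snap positions stop short of the device edges.
    "scroll-padding-inline": inline,
    // Assumption: real padding gives the first and last items room to snap there.
    "padding-inline": inline,
  };
}
```

Apply each entry with `style.setProperty`, and give the cards `scroll-snap-align: start` and `flex: none` so they snap and keep their width.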

### Declare supported display modes

Declare which modes your app supports through `appCapabilities.availableDisplayModes` in `ui/initialize`. The host responds with the modes it supports, and your app can request a switch with `ui/request-display-mode`. Claude offers `inline` and `fullscreen`. For the request, its result, and the size that Claude reports, see [Show your MCP App in the side panel or full screen](/docs/connectors/building/mcp-apps/display-modes).
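
The negotiation might look like this sketch. It assumes the request takes and returns a `{ mode }` object, and `SendRequest` and `expand` are hypothetical stand-ins for your SDK's transport. Check the linked page for the exact shapes.

```ts theme={null}
type DisplayMode = "inline" | "fullscreen";

// Sent as part of ui/initialize.
const appCapabilities: { availableDisplayModes: DisplayMode[] } = {
  availableDisplayModes: ["inline", "fullscreen"],
};

// Assumption: the request and its result both carry a `mode` field.
type SendRequest = (
  method: string,
  params: { mode: DisplayMode },
) => Promise<{ mode: DisplayMode }>;

// Hypothetical helper: asks for fullscreen only when the host listed it.
async function expand(
  hostModes: DisplayMode[],
  currentMode: DisplayMode,
  send: SendRequest,
): Promise<DisplayMode> {
  if (!hostModes.includes("fullscreen")) return currentMode;
  const result = await send("ui/request-display-mode", { mode: "fullscreen" });
  // Trust the mode the host reports rather than the one you asked for.
  return result.mode;
}
```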

### Content security policy

All external origins are blocked by default. Declare the origins each `ui://` resource needs through `_meta.ui.csp`. Put it on the content item that your `resources/read` handler returns, with the rest of the resource's `_meta.ui`. This `_meta` object declares one origin of each kind:

```json theme={null}
{
  "_meta": {
    "ui": {
      "csp": {
        "connectDomains": ["https://api.example.com"],
        "resourceDomains": ["https://cdn.example.com"],
        "frameDomains": ["https://editor.example.com"]
      }
    }
  }
}
```

Each field allows a different kind of request to the origins it lists:

* `connectDomains`: origins your app reaches with `fetch`, `XMLHttpRequest`, or a WebSocket
* `resourceDomains`: origins your app loads scripts, styles, images, fonts, media, and web workers from
* `frameDomains`: origins your app embeds in an `<iframe>`. Claude also has to allow these origins for your connector, as [Embed a website in an MCP App](/docs/connectors/building/mcp-apps/embedded-sites) explains.

Start each entry with its scheme, such as `https://` or `wss://`. In `connectDomains` and `resourceDomains`, Claude drops an entry it can't read and applies the rest. A request to a dropped origin fails with a Content Security Policy error in the browser console. If you set `baseUriDomains`, Claude ignores it and keeps the base URI on your app's own origin.
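
Since an unreadable entry only surfaces later as a console error, it can help to check entries on the server. This sketch places `_meta.ui.csp` on the content item and rejects entries with no scheme. The helper names are hypothetical, and the check doesn't reproduce Claude's own parsing.

```ts theme={null}
interface Csp {
  connectDomains?: string[];
  resourceDomains?: string[];
  frameDomains?: string[];
}

// Hypothetical helper: lists entries that don't start with "<scheme>://".
function entriesWithoutScheme(csp: Csp): string[] {
  const entries = [
    ...(csp.connectDomains ?? []),
    ...(csp.resourceDomains ?? []),
    ...(csp.frameDomains ?? []),
  ];
  return entries.filter((entry) => !/^[a-z][a-z0-9+.-]*:\/\//i.test(entry));
}

// Hypothetical helper: builds a resources/read result for a ui:// resource.
function buildReadResult(uri: string, html: string, csp: Csp) {
  const invalid = entriesWithoutScheme(csp);
  if (invalid.length > 0) {
    throw new Error(`CSP entries need a scheme: ${invalid.join(", ")}`);
  }
  return {
    contents: [
      {
        uri,
        // The MIME type an MCP App resource must have, which the SDK exports as RESOURCE_MIME_TYPE.
        mimeType: "text/html;profile=mcp-app",
        text: html,
        // The CSP goes on the content item, not on the top-level result.
        _meta: { ui: { csp } },
      },
    ],
  };
}
```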

### Viewport and layout

* Design for variable widths, from a 320pt minimum up to tablet
* Respect safe areas on notched devices
* Use full-width layouts, without side margins that waste mobile screen space
* Let content reflow gracefully, and avoid fixed-width layouts

![Viewport and layout do's and don'ts](https://mintcdn.com/claude-ai/IPtAfld1XUBVOx8m/images/mcp-apps/mobile-viewport-layout.png?fit=max\&auto=format\&n=IPtAfld1XUBVOx8m\&q=85\&s=d2244b6ff7e2d6c5e7b2c36fd2d901ed)

### Touch targets

* Minimum tap target of 44 x 44pt, per the Apple HIG and Material guidelines
* Sufficient spacing between interactive elements to prevent mis-taps
* Larger, thumb-friendly buttons rather than small text links
* Primary actions within natural thumb reach, in the lower portion of the screen

![Touch target do's and don'ts](https://mintcdn.com/claude-ai/IPtAfld1XUBVOx8m/images/mcp-apps/mobile-touch-targets.png?fit=max\&auto=format\&n=IPtAfld1XUBVOx8m\&q=85\&s=95bd5b4393d85a67b74e894331d5f4b0)

### Scrolling and gestures

On mobile touch devices, the conversation view owns vertical scrolling. When your app is rendered inline, vertical pan gestures that start inside it go to the conversation scroll instead of to your content, so a tall widget can't trap the user. The host also caps inline height and clips content that exceeds it, so fit your inline app to its content height rather than relying on an internal vertical scroll container.

Horizontal gestures, such as swiping a carousel or panning a map, and taps work normally.

If your app needs its own vertically scrollable viewport, request fullscreen presentation with `ui/request-display-mode` instead of rendering inline, as described in [Full screen](#full-screen).
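
For a long list, one option is to show only the rows that fit and offer an expand button for the rest. A minimal sketch, assuming fixed-height rows, a hypothetical `planInlineList` helper, and a `maxInlineHeight` value that you supply, since this page doesn't state the cap:

```ts theme={null}
// The button matches the 44pt minimum tap target.
const EXPAND_BUTTON_HEIGHT = 44;

// Hypothetical helper. Assumption: every row has the same height.
function planInlineList(
  rowCount: number,
  rowHeight: number,
  maxInlineHeight: number,
): { visibleRows: number; showExpandButton: boolean } {
  if (rowCount * rowHeight <= maxInlineHeight) {
    return { visibleRows: rowCount, showExpandButton: false };
  }
  // Reserve room for the button so nothing gets clipped.
  const available = maxInlineHeight - EXPAND_BUTTON_HEIGHT;
  return {
    visibleRows: Math.max(0, Math.floor(available / rowHeight)),
    showExpandButton: true,
  };
}

planInlineList(20, 48, 400); // { visibleRows: 7, showExpandButton: true }
```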

### Transitions

* Inline cards expand to fullscreen with a smooth transition
* Provide a clear visual affordance for expansion, such as a fullscreen button or tap-to-expand
* Closing fullscreen returns to the conversation at the same scroll position

![Transition from inline card to full screen](https://mintcdn.com/claude-ai/IPtAfld1XUBVOx8m/images/mcp-apps/mobile-transitions.png?fit=max\&auto=format\&n=IPtAfld1XUBVOx8m\&q=85\&s=343fe75a1428c1874568c10e02de9aa8)

### Dark mode

All views must support both light and dark themes. Use the host's style tokens, which adapt automatically, and never hardcode colors. Test both modes.

![Dark mode examples on mobile](https://mintcdn.com/claude-ai/IPtAfld1XUBVOx8m/images/mcp-apps/mobile-dark-mode.png?fit=max\&auto=format\&n=IPtAfld1XUBVOx8m\&q=85\&s=79df1abf42e75b052ad7c28ac71c4413)

### Loading states

Show skeleton screens while content loads, and match the layout structure of the final content so the swap is smooth. Avoid spinners for inline content, because skeletons feel more native.

![Loading state examples on mobile](https://mintcdn.com/claude-ai/IPtAfld1XUBVOx8m/images/mcp-apps/mobile-loading-states.png?fit=max\&auto=format\&n=IPtAfld1XUBVOx8m\&q=85\&s=9e7df0fa2294bbcbcc24bf079cbc5ff6)

## Visual design

MCP Apps should feel native to their environment while maintaining consistent visual hierarchy and accessibility standards. You can still express your brand through accent colors, custom controls, and content.

### Color

Use host tokens for all structural elements: backgrounds, text, borders, and icons. You can use your own brand colors for accents and identity, but the core UI should use the provided palette.

![Color token examples for light and dark mode](https://mintcdn.com/claude-ai/IPtAfld1XUBVOx8m/images/mcp-apps/color-tokens.png?fit=max\&auto=format\&n=IPtAfld1XUBVOx8m\&q=85\&s=173ce1948ae87b9e72b0854b5d27f4e1)

### Typography

Stick to three sizes (heading, body, and caption) and two weights (regular and emphasized). This creates clear hierarchy without visual noise.

![Typography scale examples](https://mintcdn.com/claude-ai/IPtAfld1XUBVOx8m/images/mcp-apps/typography.png?fit=max\&auto=format\&n=IPtAfld1XUBVOx8m\&q=85\&s=51ce152aab3d975ae57c5e5792dc6097)

> [!NOTE]
>
> The Figma Community File uses Anthropic Sans and Anthropic Serif. When your app runs inside Claude, the host client provides Anthropic Sans at runtime through style variables. For local development, [download and install the fonts](https://brand.anthropic.com/typography).

### Borders

Use a limited set of corner radii and border thicknesses to keep your app feeling native to the surrounding UI.

![Border radius examples](https://mintcdn.com/claude-ai/IPtAfld1XUBVOx8m/images/mcp-apps/borders.png?fit=max\&auto=format\&n=IPtAfld1XUBVOx8m\&q=85\&s=1755cc995399c9d6bf25a1405ff139f4)

### Icons

Use monochromatic, outlined icons that match the host's icon color tokens. Icons should support understanding rather than be essential to it.

![Icon style examples](https://mintcdn.com/claude-ai/IXMfN0TT8kfXbN6T/images/mcp-apps/icons.png?fit=max\&auto=format\&n=IXMfN0TT8kfXbN6T\&q=85\&s=1454f1f3e5e13107cbe543e8d6d617df)

### Declare an app icon for Claude

Claude can show an icon of your own for an MCP App, in place of your connector's icon or your listing's logo. The icon can appear in the title bar in the side panel and in full screen, and on the view's tab where the panel shows views as tabs. Where the app has an [entry point](/docs/connectors/building/mcp-apps/entry-points), the icon can also appear on the app's tile on the [**Artifacts**](https://claude.ai/artifacts) page. Declared icons aren't available in every organization or conversation.

Declare the icon in the `icons` list of your server's `serverInfo`, as an inline `data:` URI:

```ts theme={null}
import { readFileSync } from "node:fs";
import { McpServer } from "@modelcontextprotocol/sdk/server/mcp.js";

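// Encode the file as an inline data: URI, because Claude doesn't fetch icon URLs.
const icon = {
  src: `data:image/png;base64,${readFileSync("icon.png").toString("base64")}`,
  mimeType: "image/png",
};

// This object becomes serverInfo in the initialize result.
const server = new McpServer({
  name: "board",
  version: "1.0.0",
  icons: [icon],
});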
```

Your server's `initialize` result then holds the icon in `serverInfo.icons`.

A declared icon has to meet these requirements:

* **Source**: an inline `data:` URI in `src`. Claude doesn't fetch an icon from a URL. An `https:` entry for other clients can stay in the list, after the inline one
* **Format**: `data:image/png;base64,` or `data:image/jpeg;base64,`. Claude removes an inline SVG entry from `serverInfo`
* **Size**: keep the icon between 64 and 128 px and under 10 KB. Declare one inline icon in `serverInfo`. The whole object, icons included, can take about 16,000 characters of JSON, and beyond that Claude drops all of it
* **Connector**: the connector has a [Verified](/docs/connectors/verification#verified) listing, or it's a custom connector whose address matches no directory listing
* **Names**: neither the tool's [title](/docs/connectors/building/mcp-apps/entry-points#set-the-title-name-and-description-of-the-marked-tool) nor a custom connector's name includes Claude's name or Anthropic's name

When no declared icon meets the requirements, Claude shows the listing's logo or the connector's icon, and shows no error. If your icon meets the requirements and doesn't appear, your organization may not have access, or the conversation may not offer it.
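
Because a rejected icon fails silently, a local check can catch the source, format, and size problems early. This sketch uses a hypothetical `checkServerIcon` helper, reads 10 KB as 10,000 bytes (an assumption), and doesn't check pixel dimensions, the connector listing, or names.

```ts theme={null}
interface ServerInfo {
  name: string;
  version: string;
  icons: { src: string; mimeType?: string }[];
}

const ALLOWED_PREFIXES = ["data:image/png;base64,", "data:image/jpeg;base64,"];
const MAX_ICON_BYTES = 10_000; // Assumption: 10 KB taken as 10,000 bytes.
const MAX_SERVER_INFO_CHARS = 16_000; // Approximate limit from the list above.

// Hypothetical helper: returns problems found, or an empty list.
function checkServerIcon(info: ServerInfo): string[] {
  const problems: string[] = [];
  const inline = info.icons.filter((icon) => icon.src.startsWith("data:"));

  if (inline.length !== 1) {
    problems.push("declare exactly one inline icon");
  } else if (info.icons[0] !== inline[0]) {
    problems.push("put the inline icon first");
  }

  for (const icon of inline) {
    const prefix = ALLOWED_PREFIXES.find((p) => icon.src.startsWith(p));
    if (prefix === undefined) {
      problems.push("use PNG or JPEG in base64");
      continue;
    }
    // Every 4 base64 characters encode 3 bytes; "=" padding carries no data.
    const encoded = icon.src.slice(prefix.length).replace(/=+$/, "");
    if (Math.floor((encoded.length * 3) / 4) >= MAX_ICON_BYTES) {
      problems.push("keep the icon under 10 KB");
    }
  }

  if (JSON.stringify(info).length > MAX_SERVER_INFO_CHARS) {
    problems.push("serverInfo is too large");
  }
  return problems;
}
```

A 10,000-byte file encodes to 13,336 base64 characters, so one icon near the size limit fits in about 16,000 characters and two don't.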

To give each app its own icon, add an `icons` list to the tool that opens the app, in your server's `tools/list` result. Claude uses the tool's icon before the server's. To check that the field is there, [list your server's tools](/docs/connectors/building/testing#validate-with-mcp-inspector).

Version 1 of the TypeScript SDK (`@modelcontextprotocol/sdk`), which the [quickstart](/docs/connectors/building/mcp-apps/quickstart) uses, doesn't send a tool's `icons` through `registerTool` or `registerAppTool`. With it, use `serverInfo`, which gives all your apps one icon, or answer `tools/list` yourself. Version 2 (`@modelcontextprotocol/server`) sends them through `registerTool`, and through `registerAppTool` in JavaScript.
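
If you answer `tools/list` yourself, the per-tool step amounts to adding an `icons` list to each tool that opens an app. A minimal sketch of that step, with a hypothetical `addToolIcons` helper and a simplified `Tool` type, leaving out how you register the handler:

```ts theme={null}
interface Icon {
  src: string;
  mimeType: string;
}

// Simplified tool definition with only the fields this sketch touches.
interface Tool {
  name: string;
  inputSchema: { type: "object" };
  icons?: Icon[];
}

// Hypothetical helper: builds a tools/list result with per-tool icons.
function addToolIcons(
  tools: Tool[],
  iconsByTool: Map<string, Icon>,
): { tools: Tool[] } {
  return {
    tools: tools.map((tool) => {
      const icon = iconsByTool.get(tool.name);
      // Tools with no entry are returned unchanged.
      return icon ? { ...tool, icons: [icon] } : tool;
    }),
  };
}
```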

### Spacing

Maintain generous padding and logical groupings. Balance information density with readability, adapting to viewport constraints.

### Accessibility

Your app must be usable by everyone. Meet WCAG AA contrast at minimum (4.5:1 for normal text, 3:1 for large text), support keyboard navigation, and provide text alternatives for visual content. Test with assistive technologies.
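
To check a brand accent against a host background, you can compute the WCAG contrast ratio directly. This sketch assumes opaque six-digit hex colors, and the function names are hypothetical.

```ts theme={null}
// Relative luminance of an opaque "#RRGGBB" color, per the WCAG definition.
function relativeLuminance(hex: string): number {
  const [r, g, b] = [1, 3, 5].map((start) => {
    const channel = parseInt(hex.slice(start, start + 2), 16) / 255;
    // Convert the sRGB value to linear light.
    return channel <= 0.04045
      ? channel / 12.92
      : ((channel + 0.055) / 1.055) ** 2.4;
  });
  return 0.2126 * r + 0.7152 * g + 0.0722 * b;
}

// Ratio from 1 (identical colors) to 21 (black on white).
function contrastRatio(a: string, b: string): number {
  const la = relativeLuminance(a);
  const lb = relativeLuminance(b);
  return (Math.max(la, lb) + 0.05) / (Math.min(la, lb) + 0.05);
}

// AA needs 4.5:1 for normal text and 3:1 for large text.
function meetsAA(text: string, background: string, largeText = false): boolean {
  return contrastRatio(text, background) >= (largeText ? 3 : 4.5);
}
```

Run the check against both the light and dark values of a background token, because an accent that passes on `#FFFFFF` can fail on `#30302E`.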

## Interaction patterns

Some interactions belong inside your app and others belong in Claude's chat input. Drawing that boundary correctly, revealing complexity progressively, and keeping controls visible make your app feel cohesive with the conversation.

### Decide between app and chat interactions

Handle these within your app:

* Direct manipulation like sliders, toggles, and selections
* Filtering or sorting data you're already displaying
* Expanding and collapsing content sections
* Confirming or executing a prepared action, such as "Mark complete," "Send," or "Save"
* Interacting with visualizations, like hover states or clicking data points

Push these to the chat input:

* Text entry and freeform input
* Follow-up questions or requests for clarification
* Requests to modify, refine, or redo something
* Navigation to different contexts or topics
* Anything that benefits from Claude's interpretation

If the interaction requires language understanding or generates a response from Claude, it goes through chat. If it's a direct UI action on content your app already controls, handle it in the app.

When your app loads again, it starts from your HTML, so store on your server anything that you need to keep.
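
One way to do that is to save each change through a server tool and read it back on load. In this sketch, `CallTool` and the tool names `save_view_state` and `load_view_state` are hypothetical, and the load tool returns the saved value in its result's `structuredContent`.

```ts theme={null}
// Hypothetical stand-in for however your app calls a tool on your server.
type CallTool = (
  name: string,
  args: Record<string, unknown>,
) => Promise<{ structuredContent?: Record<string, unknown> }>;

const DEFAULT_FILTER = "all";

// Call when the user changes the filter. The tool name is hypothetical.
async function saveFilter(callTool: CallTool, filter: string): Promise<void> {
  await callTool("save_view_state", { filter });
}

// Call on load. Reads the saved string, if any, from structuredContent.
async function restoreFilter(callTool: CallTool): Promise<string> {
  const result = await callTool("load_view_state", {});
  const saved = result.structuredContent?.filter;
  return typeof saved === "string" ? saved : DEFAULT_FILTER;
}
```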

### Reveal complexity progressively

Reveal complexity only when users need it. The inline card might show a summary, and fullscreen mode can offer the detailed view.

### Prefer visible controls over hidden menus

Prefer controls with visible options, such as segmented buttons, toggle chips, and inline tabs, over menus and dropdowns. Menus conflict with the host container and are harder to use on mobile.

## Style variables

MCP Apps automatically receive style variables from the host client. Reference these CSS custom properties to create interfaces that feel native to Claude. The tables list each token without its leading `--`, so `color-text-primary` is `var(--color-text-primary)` in CSS. [Blend your MCP App with Claude's theme](/docs/connectors/building/mcp-apps/transparent-theming) shows how to apply them at runtime.

### Color tokens

Color tokens cover backgrounds, text, borders, and rings, with semantic accent colors that signal status. All tokens automatically adapt to light and dark mode.

| Token | Light mode | Dark mode |
| :- | :- | :- |
| **Background** | | |
| `color-background-primary` | `#FFFFFF` | `#30302E` |
| `color-background-secondary` | `#F5F4ED` | `#262624` |
| `color-background-tertiary` | `#FAF9F5` | `#141413` |
| `color-background-inverse` | `#141413` | `#FAF9F5` |
| `color-background-ghost` | `#FFFFFF (0%)` | `#30302E (0%)` |
| `color-background-info` | `#D6E4F6` | `#253E5F` |
| `color-background-danger` | `#F7ECEC` | `#602A28` |
| `color-background-success` | `#E9F1DC` | `#1B4614` |
| `color-background-warning` | `#F6EEDF` | `#483A0F` |
| `color-background-disabled` | `#FFFFFF (50%)` | `#30302E (50%)` |
| **Text** | | |
| `color-text-primary` | `#141413` | `#FAF9F5` |
| `color-text-secondary` | `#3D3D3A` | `#C2C0B6` |
| `color-text-tertiary` | `#73726C` | `#9C9A92` |
| `color-text-inverse` | `#FFFFFF` | `#141413` |
| `color-text-ghost` | `#73726C (50%)` | `#9C9A92 (50%)` |
| `color-text-info` | `#3266AD` | `#80AADD` |
| `color-text-danger` | `#7F2C28` | `#EE8884` |
| `color-text-success` | `#265B19` | `#7AB948` |
| `color-text-warning` | `#5A4815` | `#D1A041` |
| `color-text-disabled` | `#141413 (50%)` | `#FAF9F5 (50%)` |
| **Border** | | |
| `color-border-primary` | `#1F1E1D (40%)` | `#DEDCD1 (40%)` |
| `color-border-secondary` | `#1F1E1D (30%)` | `#DEDCD1 (30%)` |
| `color-border-tertiary` | `#1F1E1D (15%)` | `#DEDCD1 (15%)` |
| `color-border-inverse` | `#FFFFFF (30%)` | `#141413 (15%)` |
| `color-border-ghost` | `#1F1E1D (0%)` | `#DEDCD1 (0%)` |
| `color-border-info` | `#4682D5` | `#4682D5` |
| `color-border-danger` | `#A73D39` | `#CD5C58` |
| `color-border-success` | `#437426` | `#599130` |
| `color-border-warning` | `#805C1F` | `#A87829` |
| `color-border-disabled` | `#1F1E1D (10%)` | `#DEDCD1 (10%)` |
| **Ring** | | |
| `color-ring-primary` | `#141413 (70%)` | `#FAF9F5 (70%)` |
| `color-ring-secondary` | `#3D3D3A (70%)` | `#C2C0B6 (70%)` |
| `color-ring-inverse` | `#FFFFFF (70%)` | `#141413 (70%)` |
| `color-ring-info` | `#3266AD (50%)` | `#80AADD (50%)` |
| `color-ring-danger` | `#A73D39 (50%)` | `#CD5C58 (50%)` |
| `color-ring-success` | `#437426 (50%)` | `#599130 (50%)` |
| `color-ring-warning` | `#805C1F (50%)` | `#A87829 (50%)` |

### Typography tokens

Typography tokens cover font families, weights, sizes, and line heights.

| Token | Value |
| :- | :- |
| **Family** | |
| `font-sans` | `"Anthropic Sans, sans-serif"` |
| `font-mono` | `"ui-monospace, monospace"` |
| **Weight** | |
| `font-weight-normal` | `400` |
| `font-weight-medium` | `500` |
| `font-weight-semibold` | `600` |
| `font-weight-bold` | `700` |
| **Size** | |
| `font-text-xs-size` | `12px` |
| `font-text-sm-size` | `14px` |
| `font-text-md-size` | `16px` |
| `font-text-lg-size` | `20px` |
| `font-heading-xs-size` | `12px` |
| `font-heading-sm-size` | `14px` |
| `font-heading-md-size` | `16px` |
| `font-heading-lg-size` | `20px` |
| `font-heading-xl-size` | `24px` |
| `font-heading-2xl-size` | `28px` |
| `font-heading-3xl-size` | `36px` |
| **Line-height** | |
| `font-text-xs-line-height` | `1.4` |
| `font-text-sm-line-height` | `1.4` |
| `font-text-md-line-height` | `1.4` |
| `font-text-lg-line-height` | `1.25` |
| `font-heading-xs-line-height` | `1.4` |
| `font-heading-sm-line-height` | `1.4` |
| `font-heading-md-line-height` | `1.4` |
| `font-heading-lg-line-height` | `1.25` |
| `font-heading-xl-line-height` | `1.25` |
| `font-heading-2xl-line-height` | `1.1` |
| `font-heading-3xl-line-height` | `1` |

### Radius tokens

Radius tokens provide border radius values.

| Token | Value |
| :- | :- |
| `border-radius-xs` | `4px` |
| `border-radius-sm` | `6px` |
| `border-radius-md` | `8px` |
| `border-radius-lg` | `10px` |
| `border-radius-xl` | `12px` |
| `border-radius-full` | `9999px` |

### Border width tokens

Border width tokens provide border width values.

| Token | Value |
| :- | :- |
| `border-width-regular` | `0.5px` |

### Shadow tokens

Shadow tokens provide drop-shadow values.

| Token | Value |
| :- | :- |
| `shadow-hairline` | `0 1px 2px 0 rgba(0, 0, 0, 0.05)` |
| `shadow-sm` | `0 1px 3px 0 rgba(0, 0, 0, 0.1), 0 1px 2px -1px rgba(0, 0, 0, 0.1)` |
| `shadow-md` | `0 4px 6px -1px rgba(0, 0, 0, 0.1), 0 2px 4px -2px rgba(0, 0, 0, 0.1)` |
| `shadow-lg` | `0 10px 15px -3px rgba(0, 0, 0, 0.1), 0 4px 6px -4px rgba(0, 0, 0, 0.1)` |

### Example usage

This CSS applies the host tokens to an app container, a card, and a button:

```css theme={null}
/* Base colors and type for the whole app */
.my-app {
  background: var(--color-background-primary);
  color: var(--color-text-primary);
  font-family: var(--font-sans);
  font-size: var(--font-text-md-size);
  line-height: var(--font-text-md-line-height);
}

.card {
  background: var(--color-background-secondary);
  border-color: var(--color-border-primary);
  border-style: solid; /* Without a style, the border doesn't render */
  border-width: var(--border-width-regular);
  border-radius: var(--border-radius-md);
}

.button {
  background: var(--color-background-inverse);
  color: var(--color-text-inverse);
  font-weight: var(--font-weight-semibold);
  border-radius: var(--border-radius-md);
}
```

## Related resources

* [Blend your MCP App with Claude's theme](/docs/connectors/building/mcp-apps/transparent-theming): apply the style variables and keep your background transparent
* [Set `ui.domain` for Claude](/docs/connectors/building/mcp-apps/getting-started#set-ui-domain-for-claude): compute the sandbox origin Claude expects for your app
* [Submit a connector](/docs/connectors/building/submission#carousel-screenshots-for-mcp-apps): screenshot specifications for listing an MCP App in the directory