# Show your MCP App in the side panel or full screen
Source: https://claude.com/docs/connectors/building/mcp-apps/display-modes

Move your MCP App from the conversation to the side panel or full screen. Declare display modes, request a mode, and lay out by the size Claude reports.

When the conversation is too small for your [MCP App](/docs/connectors/building/mcp-apps/getting-started), Claude can show the app in a larger area. For example, a dashboard can stay open next to the conversation while the user continues to chat with Claude.

A view is one rendered instance of your app's UI in Claude. On the web and in Claude Desktop, Claude shows a view in these places:

* **The conversation**: the view appears inline
* **The side panel**: the view appears in a panel next to the conversation, and the conversation stays visible
* **Full screen**: the view fills the chat area

Claude reports the display mode `inline` for a view in the conversation. It reports `fullscreen` for a view in the side panel and for a view that is full screen.

The side panel isn't available in every organization or conversation, so [check whether your organization has the side panel](#check-whether-your-organization-has-the-side-panel). Except in that section, this page assumes that the conversation has the side panel.

> [!NOTE]
>
> This page is for developers whose MCP App already renders in Claude. These tasks are described on other pages:
>
> * **Choosing a display mode for your content**: see [Design guidelines](/docs/connectors/building/mcp-apps/design-guidelines#display-modes)
> * **Designing for the mobile apps**: see [Mobile guidelines](/docs/connectors/building/mcp-apps/design-guidelines#mobile-guidelines)
> * **Fixing an app that doesn't render**: see [Troubleshoot MCP Apps](/docs/connectors/building/mcp-apps/troubleshooting)

## Declare the display modes that a view supports

In the view's script, pass the list of modes as `availableDisplayModes` in the second argument of the [`App`](https://modelcontextprotocol.github.io/ext-apps/api/classes/app.App.html) constructor. If your view works in both modes, list both, as in `{ availableDisplayModes: ["inline", "fullscreen"] }`. How Claude shows the view depends on the list:

* **No list**: Claude treats the view as supporting both modes
* **An empty list, or a list without `fullscreen`**: Claude shows no expand button above the view, and doesn't automatically move the view out of the conversation
* **`fullscreen` without `inline`**: a card appears in the conversation in place of the view.
  * When the user opens the view from the card, it opens in the side panel, or full screen where the panel can't open.
  * When Claude calls the tool, Claude also tries to open the view in the side panel without a click.
  * Behind its card, the view can stop running, for example when the user hasn't seen it yet or after it requests `inline`. When it loads again, it starts over from your HTML, without its earlier in-memory state.

If you list a value that the [MCP Apps SDK](https://modelcontextprotocol.github.io/ext-apps/api/index.html) doesn't define, such as `sidebar`, [the view doesn't start](#invalid-params-error-when-a-view-starts-or-requests-a-mode).
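
The rules in this section can be sketched as a small function that predicts how a view appears in the conversation for a given list. This is a model of the behavior described on this page, not Claude's code, and it assumes that the conversation has the side panel. The names `Appearance` and `appearanceInConversation` are hypothetical.

```ts
// The values that the SDK defines.
type DisplayMode = "inline" | "fullscreen" | "pip";

// Hypothetical labels for the three cases described on this page.
type Appearance = "inline with expand button" | "inline without expand button" | "card";

// Hypothetical helper. Assumes that the conversation has the side panel.
function appearanceInConversation(modes?: DisplayMode[]): Appearance {
  // No list: the view counts as supporting both modes.
  const supported: DisplayMode[] = modes ?? ["inline", "fullscreen"];

  // An empty list also lands here, because it doesn't include "fullscreen".
  if (!supported.includes("fullscreen")) {
    return "inline without expand button";
  }

  // "fullscreen" without "inline": a card takes the place of the view.
  return supported.includes("inline") ? "inline with expand button" : "card";
}
```

An omitted list and an empty list give opposite results, so don't default a missing value to `[]`.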

## Open a view in the side panel without a click

To ask Claude to open a view in the side panel without a click, set `preferredDisplayMode` to `fullscreen` on your server.

Put the field in `_meta.ui` of the view's `ui://` resource, on the content item in the `resources/read` result. This example shows that content item:

```json theme={null}
{
  "uri": "ui://example/home",
  "mimeType": "text/html;profile=mcp-app",
  "text": "<!DOCTYPE html>...",
  "_meta": { "ui": { "preferredDisplayMode": "fullscreen" } }
}
```

With the SDK, return this item in `contents` from the [read callback](/docs/connectors/building/mcp-apps/quickstart#add-the-ui-to-the-tool) that you pass to `registerAppResource()`.
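
A minimal sketch of such a read callback shows where the item sits in the result. The names `readHome` and `HOME_HTML` are hypothetical, and the HTML is a placeholder for your view's real markup.

```ts
// Hypothetical placeholder. A real server returns the view's own HTML.
const HOME_HTML = "<!DOCTYPE html><html><body><h1>Home</h1></body></html>";

// Hypothetical read callback for the ui://example/home resource.
async function readHome() {
  return {
    contents: [
      {
        uri: "ui://example/home",
        mimeType: "text/html;profile=mcp-app",
        text: HOME_HTML,
        // The preference goes on the content item, not on the top-level result.
        _meta: { ui: { preferredDisplayMode: "fullscreen" } },
      },
    ],
  };
}
```

The SDK's types don't include `preferredDisplayMode`.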

To test the preference, start a new conversation and ask Claude to open your app. The view opens in the side panel, and its [`displayMode`](#lay-out-a-view-by-the-size-that-claude-reports) is `fullscreen`.

> [!NOTE]
>
> `preferredDisplayMode` is an extension to `_meta.ui`. It isn't part of the MCP Apps specification or the SDK's types, so don't expect other hosts to read it. The place where you declare it can change.

Claude applies the preference as follows:

* **Timing**: Claude tries once to move the view, after the view has started and the tool call has returned without an error
* **Full screen**: the preference targets the side panel only, and doesn't open the view full screen
* **If the view doesn't move**: check [why a view with a preference stays in the conversation](#a-view-with-preferreddisplaymode-stays-in-the-conversation)

## Request full screen from a click or key press

To let the user move your view out of the conversation, give the view a button that requests `fullscreen`. In the view's script, call [`requestDisplayMode`](https://modelcontextprotocol.github.io/ext-apps/api/classes/app.App.html#requestdisplaymode) with `fullscreen` directly inside a click or key handler. The outcome depends on whether the user just interacted with the view:

* **With a recent click or key press in the view**: Claude opens the view in the side panel, where the mode is also `fullscreen`
* **Without one**: Claude refuses the request

The following sample is the script for a view. To run it, add `<button id="expand">` to the view's HTML, and use `@modelcontextprotocol/ext-apps` 1.4.0 or later, which the `app.addEventListener` call requires.

The sample declares both modes, shows the button only where Claude offers `fullscreen`, and applies a compact layout when the view is narrower than 600 pixels:

```ts theme={null}
import { App } from "@modelcontextprotocol/ext-apps";

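// The second argument declares the display modes that the view supports.
const app = new App(
  { name: "example-app", version: "1.0.0" },
  { availableDisplayModes: ["inline", "fullscreen"] }
);
const expandButton = document.querySelector<HTMLButtonElement>("#expand")!;

function layOut() {
  const context = app.getHostContext();
  const size = context?.containerDimensions;
  // Hide the button if Claude doesn't offer fullscreen, or the view is already in that mode.
  const canExpand = context?.availableDisplayModes?.includes("fullscreen") ?? false;
  expandButton.hidden = !canExpand || context?.displayMode === "fullscreen";
  // Choose the layout from the reported width, not from the display mode.
  document.body.classList.toggle("compact", !!size && "width" in size && size.width < 600);
}

// Lay out again whenever the mode or the size changes.
app.addEventListener("hostcontextchanged", layOut);
expandButton.addEventListener("click", async () => {
  // Send the request directly inside the handler, while the click is recent.
  const { mode } = await app.requestDisplayMode({ mode: "fullscreen" });
  console.log(`Claude set the display mode to ${mode}`);
});

// Connect to Claude, then apply the first layout.
await app.connect();
layOut();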
```

To test the sample, click the button in Claude. The view moves to the side panel, the button disappears, and [the view's console](/docs/connectors/building/mcp-apps/troubleshooting#open-developer-tools) shows `Claude set the display mode to fullscreen`.

Where the side panel can't open, such as in a narrow window or a browser without `Element.moveBefore`, the view opens full screen if Claude offers that mode.

### Read the result of `requestDisplayMode`

When you call `requestDisplayMode`, the SDK sends a `ui/request-display-mode` request, and the call resolves with the mode that Claude set. The call also resolves when Claude refuses the request.

To find out whether Claude granted the request, compare the returned `mode` with the mode that you requested:

| Outcome | Returned `mode` | What happens to the view |
| - | - | - |
| Claude grants a `fullscreen` request | `fullscreen` | The view moves, and then receives host context changes with the new `displayMode` and size |
| Claude refuses the request | The view's existing mode | The view doesn't move |
| You request `fullscreen` from the side panel | `fullscreen` | The view stays in the side panel |
| You request a value that the SDK doesn't define | None | The promise rejects with an invalid params error |

To return a view that supports `inline` to the conversation, request `inline`. If Claude refuses a request, check [what a request needs](#the-returned-mode-differs-from-the-mode-that-you-requested).
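
The comparison can be sketched as a small wrapper that turns the result into a boolean. The names `ModeRequester` and `tryDisplayMode` are hypothetical, and the interface is an assumed, simplified stand-in for the `App` instance.

```ts
type DisplayMode = "inline" | "fullscreen" | "pip";

// Hypothetical, simplified stand-in for the part of App that this sketch uses.
interface ModeRequester {
  requestDisplayMode(params: { mode: DisplayMode }): Promise<{ mode: DisplayMode }>;
}

// Hypothetical helper. Resolves to true when the returned mode matches the request.
async function tryDisplayMode(app: ModeRequester, requested: DisplayMode): Promise<boolean> {
  // A refusal resolves with the existing mode, so a catch block doesn't detect it.
  const { mode } = await app.requestDisplayMode({ mode: requested });
  return mode === requested;
}
```

A `true` result doesn't always mean that the view moved: a `fullscreen` request from the side panel returns `fullscreen` and leaves the view where it is.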

## Lay out a view by the size that Claude reports

In the view's script, choose your layout from `hostContext.containerDimensions`, which gives the size of the view's container in pixels. `containerDimensions` has these fields in each mode:

* **In `fullscreen` mode**: `width` and `height`, once Claude has measured the container
* **In `inline` mode**: `width` and `maxHeight`

> [!NOTE]
>
> You can read the current mode from the `displayMode` field of the [host context](https://modelcontextprotocol.github.io/ext-apps/api/interfaces/app.McpUiHostContext.html). The value is `fullscreen` in both the side panel and full screen, so it doesn't tell you how much space the view has.

Lay out again on each [`hostcontextchanged`](https://modelcontextprotocol.github.io/ext-apps/api/types/app.AppEventMap.html) event, as [the sample that requests full screen](#request-full-screen-from-a-click-or-key-press) does. The mode and the size both change during a view's life, for example when the user drags the panel's edge, moves the view to full screen, or narrows the window.

Design for these side panel widths:

* **Opening width**: about half the width of the chat area by default
* **Minimum width**: about 320 pixels
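
A minimal sketch of a size-based layout reads only `containerDimensions`, so the same code covers the conversation, the side panel, and full screen. The name `chooseLayout`, the simplified `ContainerSize` type, and the 600 and 1000 pixel breakpoints are assumptions for illustration.

```ts
// Assumed, simplified shape of hostContext.containerDimensions.
interface ContainerSize {
  width?: number;
  height?: number;
  maxHeight?: number;
}

interface Layout {
  columns: 1 | 2 | 3;
  availableHeight: number | undefined;
}

// Hypothetical helper with hypothetical breakpoints.
function chooseLayout(size: ContainerSize | undefined): Layout {
  // Treat a size that Claude hasn't measured yet as narrow.
  const width = size?.width ?? 0;
  const columns = width < 600 ? 1 : width < 1000 ? 2 : 3;

  // fullscreen mode reports height, and inline mode reports maxHeight.
  const availableHeight = size?.height ?? size?.maxHeight;

  return { columns, availableHeight };
}
```

Falling back to one column before the first measurement keeps the view usable at the minimum panel width.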

Keep controls within [`safeAreaInsets`](/docs/connectors/building/mcp-apps/design-guidelines#safe-areas). In the side panel, Claude reports an inset on the edge next to the conversation.
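
One way to respect the insets is to add them to the view's padding. This sketch assumes that `safeAreaInsets` has `top`, `right`, `bottom`, and `left` values in pixels. The name `paddingFor` and the 8 pixel base padding are hypothetical.

```ts
// Assumed shape of hostContext.safeAreaInsets, in pixels.
interface Insets {
  top: number;
  right: number;
  bottom: number;
  left: number;
}

// Hypothetical helper. Builds a CSS padding value from the insets.
function paddingFor(insets: Insets | undefined, base = 8): string {
  // With no reported insets, only the base padding applies.
  const { top, right, bottom, left } = insets ?? { top: 0, right: 0, bottom: 0, left: 0 };

  // The CSS padding shorthand takes its values in top, right, bottom, left order.
  return [top, right, bottom, left].map((inset) => `${inset + base}px`).join(" ");
}
```

In your layout function, you could then set `document.body.style.padding = paddingFor(app.getHostContext()?.safeAreaInsets)`.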

## Check whether your organization has the side panel

To check your access to the side panel, use a view that supports `fullscreen`:

1. Reload Claude on the web, or reload the main Claude Desktop window
2. Open your app in a conversation that has the [unified Claude experience](https://support.claude.com/en/articles/16761823-claude-cowork-and-chat-are-one-claude), which combines chat and Cowork. If the message box offers a choice of **Chat** or **Cowork**, your account doesn't have the unified experience.
3. Look for the expand button, an icon that Claude shows above an inline view. A user clicks it to open the view in the side panel, or full screen where the panel can't open.

If Claude shows no expand button, your organization may not have access. Keep your app working without the side panel.

### Views in a conversation without the side panel

Keep your own full-screen button in the view, and expect this behavior:

* **A `fullscreen` request**: where the side panel isn't available, the view opens full screen when you request `fullscreen` from a click or key press in the view, if Claude offers that mode
* **`fullscreen` without `inline`**: in an organization without the side panel, a view that lists `fullscreen` but not `inline` appears in the conversation
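
Your own button doesn't need to know whether the side panel exists. This sketch picks the mode that a toggle button should request from the host context alone, assuming that the view supports both modes. The name `toggleTarget` and the simplified `ModeContext` type are hypothetical.

```ts
type DisplayMode = "inline" | "fullscreen" | "pip";

// Assumed, simplified subset of the host context.
interface ModeContext {
  displayMode?: DisplayMode;
  availableDisplayModes?: DisplayMode[];
}

// Hypothetical helper. Returns undefined when the button should be hidden.
function toggleTarget(context: ModeContext | undefined): DisplayMode | undefined {
  // Expand from the conversation, or return to it from fullscreen mode.
  const target: DisplayMode = context?.displayMode === "fullscreen" ? "inline" : "fullscreen";

  // Request only a mode that Claude offers.
  return context?.availableDisplayModes?.includes(target) ? target : undefined;
}
```

Claude then decides whether a granted `fullscreen` request opens the side panel or full screen.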

## What happens to an open view when Claude calls a tool

Claude opens a new view for each new tool call. If the new view supports `fullscreen`, it can replace a view that is already open in the side panel or full screen:

* **The open view is full screen**: the new view can replace it, whichever connector the open view came from.
  * The new view must send `ui/notifications/initialized` within 15 seconds of when Claude starts to load it. `app.connect()` sends that notification.
  * The 15 seconds include reading the `ui://` resource and loading the view.
  * A view that starts later appears in the conversation, behind the full-screen view.
* **The open view is in the side panel**: the new view replaces it if both views came from the same connector
* **The new view lists `fullscreen` but not `inline`**: if the side panel shows something else, such as a file or another connector's view, the new view waits behind its card in the conversation

A replaced view that supports `inline` returns to the conversation, and its `displayMode` becomes `inline`. To stop a replaced view from acting on outdated data, see [Supersede older widget instances](/docs/connectors/building/mcp-apps/instance-supersession).
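
To stay within the 15-second limit, one approach is to connect before any slow work. This is a minimal sketch of that order. The names `Connectable`, `startView`, `loadData`, and `render` are hypothetical, and the interface is an assumed stand-in for the `App` instance.

```ts
// Hypothetical, simplified stand-in for the part of App that this sketch uses.
interface Connectable {
  connect(): Promise<void>;
}

// Hypothetical helper. loadData and render stand for your own code.
async function startView<T>(
  app: Connectable,
  loadData: () => Promise<T>,
  render: (data: T) => void
): Promise<void> {
  // Connect first, so that slow work doesn't delay ui/notifications/initialized.
  await app.connect();

  // Load and render after the view has started.
  render(await loadData());
}
```

The limit also covers reading the `ui://` resource and loading the view, so a small HTML payload helps too.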

## Troubleshoot display modes

To read what your view logs, such as the mode that a request returned, [open developer tools](/docs/connectors/building/mcp-apps/troubleshooting#open-developer-tools).

### The returned `mode` differs from the mode that you requested

Claude refused the request, and the view didn't move. Check that the request meets requirements such as these:

* **A recent click or key press in the view**: Claude refuses a `fullscreen` request with no recent press, such as a request when the view loads or from a timer
* **Focus in the view**: the view must also have focus. On a button that requests `fullscreen`, don't cancel `mousedown`, because canceling it stops the click from moving focus.
* **A mode that Claude offers**: the requested mode must be in `hostContext.availableDisplayModes`. Check the list before you show your own button.
  * Claude lists `inline` and `fullscreen` there.
  * It lists only `inline` where views can't leave the conversation, such as a chat in its own Claude Desktop window.
* **No open prompt when the view returns to the conversation**: while an approval or sign-in prompt is open, Claude refuses an `inline` request from the side panel
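
To narrow down why Claude refused a `fullscreen` request, you can log which of these requirements look unmet just before you send it. This is a debugging sketch, not Claude's check. The names `RequestState` and `unmetRequirements` are hypothetical.

```ts
// Hypothetical snapshot of the view's state just before the request.
interface RequestState {
  hasRecentPress: boolean;
  hasFocus: boolean;
  offeredModes: string[];
}

// Hypothetical helper. Lists the requirements for a fullscreen request that look unmet.
function unmetRequirements(state: RequestState): string[] {
  const unmet: string[] = [];
  if (!state.hasRecentPress) unmet.push("no recent click or key press");
  if (!state.hasFocus) unmet.push("the view doesn't have focus");
  if (!state.offeredModes.includes("fullscreen")) unmet.push("Claude doesn't offer fullscreen");
  return unmet;
}
```

In the view, you could fill `hasFocus` from `document.hasFocus()` and `offeredModes` from `hostContext.availableDisplayModes`. For `hasRecentPress`, the browser's `navigator.userActivation.isActive` is a possible approximation, but it might not match the check that Claude makes.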

### A view with `preferredDisplayMode` stays in the conversation

The view stays in the conversation in cases such as these:

* **The side panel shows something else**: such as a file, an artifact, or another connector's view
* **The user closed your view**: earlier in the same conversation, they closed the side panel while it showed a view from your connector. Where the panel shows views as tabs, closing the last tab of your connector's views counts too. This case no longer applies after the user opens one of your connector's views with the expand button, or reloads the page.
* **The side panel can't open**: for example, the window is narrow, or the side panel isn't available in the conversation
* **The view doesn't support `fullscreen`**: your [`availableDisplayModes`](#declare-the-display-modes-that-a-view-supports) list doesn't include the mode

### Invalid params error when a view starts or requests a mode

If you list a value that the SDK doesn't define, such as `sidebar`, in `availableDisplayModes`, `ui/initialize` fails with an invalid params error. `app.connect()` then rejects, and the view doesn't start.

If you pass such a value to `requestDisplayMode`, that call also rejects with an invalid params error. The SDK defines the values `inline`, `fullscreen`, and `pip`.
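
If the modes come from configuration or another untyped source, a check before you pass them to the SDK gives a clearer error. This is a minimal sketch, and the names `isDisplayMode` and `checkModes` are hypothetical.

```ts
// The values that the SDK defines.
const SDK_MODES = ["inline", "fullscreen", "pip"] as const;
type DisplayMode = (typeof SDK_MODES)[number];

// Hypothetical type guard for a single value.
function isDisplayMode(value: string): value is DisplayMode {
  return (SDK_MODES as readonly string[]).includes(value);
}

// Hypothetical helper. Throws on the first undefined mode, and otherwise returns a typed list.
function checkModes(values: string[]): DisplayMode[] {
  for (const value of values) {
    if (!isDisplayMode(value)) {
      throw new Error(`Unknown display mode: ${value}`);
    }
  }
  return values.filter(isDisplayMode);
}
```

The helper throws instead of dropping the unknown value, because a silently shortened list can change how Claude shows the view.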

## Next steps

* [Let Claude call tools in your MCP App](/docs/connectors/building/mcp-apps/app-tools): let Claude change what the user has open in the view
* [Let people open your MCP App without asking Claude](/docs/connectors/building/mcp-apps/entry-points): list your app in Claude so that people open it themselves