# Download files from your MCP App
Source: https://claude.com/docs/connectors/building/mcp-apps/download-files

Save a file from your MCP App to the user's device with app.downloadFile. Handle the result, fix rejected requests, and avoid refused file types.

You can save a file, such as a CSV file or an image, from your [MCP App](/docs/connectors/building/mcp-apps/getting-started) to the user's device. For example, in a shopping list app, a user clicks an export button to save the list as a CSV file. Claude asks the user to confirm before the download starts.

Your app's UI runs in a sandboxed frame in Claude, where `<a download>` links, `blob:` URLs, and `data:` URLs don't start a download. Send each export through [`app.downloadFile`](https://modelcontextprotocol.github.io/ext-apps/api/classes/app.App.html#downloadfile) instead.

This page is for developers whose MCP App already renders in Claude.

> [!NOTE]
>
> These cases are covered on other pages:
>
> * **Building your first MCP App**: see [Add an interactive UI to your MCP server](/docs/connectors/building/mcp-apps/quickstart)
> * **Returning a file to Claude from a tool**: see [Support file uploads and downloads](/docs/connectors/building/files)

## Send a file from a view

A view is one rendered instance of your app's UI in Claude.

To save a file, call `app.downloadFile` from the view's script and pass it the file's contents. The user sees the **Download file** dialog, or **Download files** for several files. The dialog lists the files in your request, and the user clicks **Download** to start the download.

`app.downloadFile` requires `@modelcontextprotocol/ext-apps` 1.1.2 or later.

### Check whether Claude offers downloads

Claude doesn't offer downloads everywhere that your view can appear, so check each time a view starts. After `app.connect()` resolves, read `app.getHostCapabilities()?.downloadFile` in the view's script:

* **If `downloadFile` is set**: show your export control
* **If `downloadFile` isn't set**: offer the content another way, such as text that the user can copy
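
The following minimal sketch turns this check into a choice between the two cases. `chooseExportMode`, `ExportMode`, and `CapabilitySource` are hypothetical names, and `CapabilitySource` is an assumed stand-in for the part of `App` that the check reads:

```ts
// Assumption: a minimal stand-in for `App`, not a type from the SDK.
interface CapabilitySource {
  getHostCapabilities(): { downloadFile?: unknown } | undefined;
}

// Hypothetical names for the two ways to offer the content.
type ExportMode = "download" | "copy";

// Hypothetical helper. Call it only after `app.connect()` resolves.
function chooseExportMode(app: CapabilitySource): ExportMode {
  // Missing capabilities and a missing `downloadFile` both fall back to copyable text.
  return app.getHostCapabilities()?.downloadFile ? "download" : "copy";
}
```

Call `chooseExportMode(app)` each time a view starts instead of storing the answer, because the next view might appear somewhere that doesn't offer downloads.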

### Add an export button to a view

Send the download request when the user clicks a control in the view, while the view is on screen, so that the user expects the dialog.

To run this sample, add `<button id="export">` and an element with `id="status"` to the view's HTML. The sample ignores clicks while a request is pending and removes the button where Claude doesn't offer downloads:

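```ts
import { App } from "@modelcontextprotocol/ext-apps";

const app = new App({ name: "Shopping list", version: "1.0.0" });
// Read host capabilities only after the connection resolves.
await app.connect();

const button = document.querySelector("#export");
const status = document.querySelector("#status");

if (app.getHostCapabilities()?.downloadFile) {
  // True while a request is pending, so the view sends one request at a time.
  let waiting = false;
  button?.addEventListener("click", async () => {
    if (waiting) {
      return;
    }
    waiting = true;
    let message = "Download started.";
    try {
      const { isError } = await app.downloadFile(
        {
          contents: [
            {
              type: "resource",
              resource: {
                // The last path segment becomes the saved file's name.
                uri: "file:///shopping-list.csv",
                mimeType: "text/csv",
                text: "item,quantity\nmilk,2\n"
              }
            }
          ]
        },
        // Wait up to 10 minutes instead of the default 60 seconds.
        { timeout: 600_000 }
      );
      if (isError) {
        // Refused, canceled, dialog closed, or not started: the result doesn't say which.
        message = "The download didn't finish.";
      }
    } catch {
      // After a timeout the dialog can still work, so don't claim that nothing was saved.
      message = "The download couldn't be confirmed.";
    }
    waiting = false;
    if (status) {
      status.textContent = message;
    }
  });
} else {
  // Claude doesn't offer downloads here, so remove the control.
  button?.remove();
}
```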

Open the view in Claude and click the button. The **Download file** dialog appears and lists `shopping-list.csv`.

### Build the `contents` of a download request

Put each file's data and name inside the request's `contents`, and don't include links:

* **File data**: use the `text` field for text and the `blob` field for binary data. Encode `blob` as standard base64 with no `data:` prefix.
* **Links**: omit `resource_link` items, because Claude doesn't fetch them for the view. If you send only `resource_link` items, Claude refuses the request. If you mix them with files, Claude might also refuse the request.
* **File name**: end `uri` with a name and an extension, such as `file:///report.csv`. The last path segment becomes the saved file's name.
* **Characters in the file name**: write a literal space instead of `%20`, because percent-encoding isn't decoded.
  * Characters such as `%`, `:`, `"`, `*`, `<`, `>`, `|`, `~`, and `\` become `_`.
* **Several files**: to send several files in one request, add one item to `contents` for each file.
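
These rules can be sketched as a few helpers that build a request with one text file and one binary file. All helper names, the file names, and the `FileItem` type are hypothetical. `previewSavedName` only approximates Claude's renaming, because it covers just the characters listed above:

```ts
// Assumption: item shapes modeled on the export sample, not the SDK's own types.
type FileItem = {
  type: "resource";
  resource:
    | { uri: string; mimeType: string; text: string }
    | { uri: string; mimeType: string; blob: string };
};

// Hypothetical helper. Encodes bytes as standard base64 with no `data:` prefix.
function toBase64(bytes: Uint8Array): string {
  let binary = "";
  for (const byte of bytes) {
    binary += String.fromCharCode(byte);
  }
  return btoa(binary);
}

// Hypothetical helper. The name isn't percent-encoded, so spaces stay literal.
function fileUri(name: string): string {
  return `file:///${name}`;
}

// Hypothetical helper for text content.
function textFile(name: string, mimeType: string, text: string): FileItem {
  return { type: "resource", resource: { uri: fileUri(name), mimeType, text } };
}

// Hypothetical helper for binary content.
function binaryFile(name: string, mimeType: string, bytes: Uint8Array): FileItem {
  return {
    type: "resource",
    resource: { uri: fileUri(name), mimeType, blob: toBase64(bytes) }
  };
}

// Hypothetical preview of the saved name. Claude might replace more characters.
function previewSavedName(uri: string): string {
  const lastSegment = uri.slice(uri.lastIndexOf("/") + 1);
  return lastSegment.replace(/[%:"*<>|~\\]/g, "_");
}

// Hypothetical example: a CSV file and a PNG image in one request.
function buildContents(csv: string, png: Uint8Array): FileItem[] {
  return [
    textFile("shopping list.csv", "text/csv", csv),
    binaryFile("shopping list.png", "image/png", png)
  ];
}
```

Pass the result as `app.downloadFile({ contents: buildContents(csv, png) })`. Under these rules, `file:///my%20list.csv` would be saved as `my_20list.csv`, which is why `fileUri` keeps the space literal.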

### Send one download request at a time

Wait for the result of one request before you send the next. If you send a second request from the same view while the **Download file** dialog is open, one of the two requests [ends with `isError: true`](#handle-the-result-of-a-download-request).
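
If several controls in one view can export, one option is a shared promise chain that starts each request only after the previous one settles. This is a minimal sketch, and `createDownloadQueue` and `enqueue` are hypothetical names, not part of the SDK:

```ts
// Hypothetical helper. Create one queue per view and share it between controls.
function createDownloadQueue() {
  // Settles when the most recently queued request has resolved or rejected.
  let tail: Promise<unknown> = Promise.resolve();

  return function enqueue<T>(send: () => Promise<T>): Promise<T> {
    // Start this request only after the previous one settles.
    const result = tail.then(() => send());
    // Ignore a rejection here so that one failure doesn't block later requests.
    // The caller still receives the rejection through `result`.
    tail = result.catch(() => undefined);
    return result;
  };
}
```

Wrap each call as `enqueue(() => app.downloadFile({ contents }))`. The queue moves on when a request times out, even though the dialog can still be open, so pair it with a long `timeout`. When the files belong together, a single request with several files avoids the queue.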

## Handle the result of a download request

Read `isError` in the result of `app.downloadFile`:

* **`false`**: Claude started the download
* **`true`**: tell the user that the download didn't finish

When `isError` is `true`, the result doesn't tell you which of these cases occurred:

* Claude refused the request
* The user canceled
* Claude closed the **Download file** dialog
* Claude couldn't start the download

If no dialog appeared, check the [file types that Claude refuses](#file-types-that-claude-refuses). If the promise rejects and you receive no result, catch the error and [find its cause](#troubleshoot-a-rejected-download-request).
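
A request therefore ends in one of three ways: started, not finished, or rejected. The following sketch collects them in one value. `runDownload`, `DownloadOutcome`, and the `kind` labels are hypothetical, and the result type is an assumed subset of what `app.downloadFile` returns:

```ts
// Hypothetical labels for the three ways a request can end.
type DownloadOutcome =
  | { kind: "started" }
  | { kind: "not-finished" }
  | { kind: "rejected"; error: unknown };

// Hypothetical wrapper. Assumption: only `isError` is read from the result.
async function runDownload(
  send: () => Promise<{ isError?: boolean }>
): Promise<DownloadOutcome> {
  try {
    const { isError } = await send();
    // One label covers all four `isError` cases, because the result doesn't separate them.
    return isError ? { kind: "not-finished" } : { kind: "started" };
  } catch (error) {
    // No result arrived. Keep the error so that the caller can find its cause.
    return { kind: "rejected", error };
  }
}
```

Call it as `await runDownload(() => app.downloadFile({ contents }))` and branch on `kind`.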

## File types that Claude refuses

If you send a file whose name ends in an extension on Claude's blocked list, Claude refuses the file.

* **Blocked**: the list includes programs, installers, shortcuts, and some script types. Blocked extensions include `.exe`, `.bat`, `.js`, `.jar`, `.dmg`, and `.lnk`.
* **Saved after the user confirms the download**: other script types, such as `.py` and `.sh`

If Claude refuses one file in a request, it refuses the whole request. No dialog appears, and the result has `isError: true`.
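
Because one refused file stops the whole request, you might filter file names before you send them. This sketch knows only the extensions named on this page, which aren't the full list. The helper names are hypothetical:

```ts
// Partial list: only the blocked extensions named on this page.
const KNOWN_BLOCKED = new Set([".exe", ".bat", ".js", ".jar", ".dmg", ".lnk"]);

// Hypothetical helper.
function isKnownBlocked(name: string): boolean {
  const dot = name.lastIndexOf(".");
  return dot !== -1 && KNOWN_BLOCKED.has(name.slice(dot));
}

// Hypothetical helper. Separates names to send from names to offer another way.
function splitByExtension(names: string[]): { send: string[]; skip: string[] } {
  return {
    send: names.filter((name) => !isKnownBlocked(name)),
    skip: names.filter((name) => isKnownBlocked(name))
  };
}
```

Claude can still refuse a name that passes this check, so read `isError` in every result.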

## Troubleshoot a rejected download request

For failures outside [the `isError` cases](#handle-the-result-of-a-download-request), the promise from `app.downloadFile` rejects. Read the error's message and `code`.

### `Invalid params for ui/download-file`

The error's message includes this text when you send a malformed request. Causes include a `blob` that isn't [standard base64](#build-the-contents-of-a-download-request) and an item that has no `uri`.
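
One way to end up with a malformed `blob` is to pass a `data:` URL, such as the string that a canvas's `toDataURL()` method returns. The following sketch removes the prefix and checks the rest before you send it. `toBlobField` is a hypothetical helper, and it assumes that standard base64 means the `+` and `/` alphabet with `=` padding:

```ts
// Hypothetical helper. Returns a value for the `blob` field, or throws.
function toBlobField(value: string): string {
  // Remove a prefix such as "data:image/png;base64," if there is one.
  const base64 = value.replace(/^data:[^,]*;base64,/, "");
  // Assumption: padded standard base64. This rejects the URL-safe "-" and "_".
  const isStandard =
    base64.length % 4 === 0 && /^[A-Za-z0-9+/]*={0,2}$/.test(base64);
  if (!isStandard) {
    throw new Error("The blob isn't standard base64.");
  }
  return base64;
}
```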

### `Request timed out`

The error's message includes this text when the [MCP Apps SDK](https://modelcontextprotocol.github.io/ext-apps/api/index.html) stops waiting for a result, after 60 seconds by default. Claude sets no time limit on the **Download file** dialog. To wait longer, pass `timeout` in milliseconds in the second argument to `app.downloadFile`, such as `{ timeout: 600_000 }`.

After a timeout, the dialog can remain open with a working **Download** button. The user can still save the file, so don't tell them that nothing was saved.

### Code `-32601`, `Method not found`

Claude doesn't offer downloads where this view appears. [Check `app.getHostCapabilities()?.downloadFile`](#check-whether-claude-offers-downloads) before you send the request.
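
The three errors in this section can be told apart in a `catch` block by reading the message and `code`. In this minimal sketch, `classifyRejection`, the cause labels, and the user-facing messages are hypothetical, and the error is assumed to expose `message` and `code` as properties:

```ts
// Hypothetical labels for the causes described in this section.
type RejectionCause = "malformed" | "timed-out" | "unsupported" | "unknown";

// Hypothetical helper. Assumption: `message` and `code` are properties of the error.
function classifyRejection(error: unknown): RejectionCause {
  const { message, code } = (error ?? {}) as { message?: unknown; code?: unknown };
  const text = typeof message === "string" ? message : "";
  if (code === -32601) {
    return "unsupported";
  }
  // Match on substrings, because the message can include other text.
  if (text.includes("Invalid params for ui/download-file")) {
    return "malformed";
  }
  if (text.includes("Request timed out")) {
    return "timed-out";
  }
  return "unknown";
}

// Hypothetical messages. The timeout message doesn't claim that nothing was saved.
const REJECTION_MESSAGES: Record<RejectionCause, string> = {
  malformed: "The file couldn't be prepared for download.",
  "timed-out": "The download couldn't be confirmed. The dialog might still be open.",
  unsupported: "Downloads aren't available here.",
  unknown: "The download couldn't be confirmed."
};
```

In the `catch` block, show `REJECTION_MESSAGES[classifyRejection(error)]` to the user.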

## Next steps

* [Open external links from MCP Apps](/docs/connectors/building/mcp-apps/external-links): take the user to a URL outside Claude
* [Design guidelines](/docs/connectors/building/mcp-apps/design-guidelines#interaction-patterns): decide which interactions belong in the app and which in the conversation
* [Troubleshoot MCP Apps](/docs/connectors/building/mcp-apps/troubleshooting): open developer tools to inspect the view's requests