# Embed a website in an MCP App
Source: https://claude.com/docs/connectors/building/mcp-apps/embedded-sites

Embed your own website in an MCP App. Declare its origin in frameDomains, check whether it loads for your connector, and set your site's frame-ancestors header.

An embedded site is a website that your [MCP App](/docs/connectors/building/mcp-apps/getting-started) loads in an `<iframe>` inside its view. A view is one rendered instance of your app's UI in Claude. For example, you can show your product's own editor or dashboard in a view.

This page is for developers who have a working MCP App in Claude, served by a remote MCP server.

> [!NOTE]
>
> These cases are covered on other pages:
>
> * **Opening a site in a new tab instead**: see [Open external links from MCP Apps](/docs/connectors/building/mcp-apps/external-links)
> * **Building your first MCP App**: see [Add an interactive UI to your MCP server](/docs/connectors/building/mcp-apps/quickstart)

You declare your site's origin, and Claude has to allow that origin for your connector. Before you build, check these points:

* **Where sites load**: Claude applies different rules to directory connectors and custom connectors, so start with [where embedded sites load](#where-embedded-sites-load)
* **Device features**: check [which device features your connector's views lose](#device-features-in-views-that-embed-sites), such as the camera
* **Sign-in**: Claude passes no session to your site, so plan [how users sign in](#sign-a-user-in-to-an-embedded-site)

## Where embedded sites load

Claude has to allow a site's origin for your connector before the site loads. The rules depend on which kind of connector you have:

* **Directory connector**: a connector that has a listing in the [Connectors Directory](/docs/connectors/directory)
* **Custom connector**: a connector that a user adds to Claude by URL

| Your connector | When a site loads |
| - | - |
| Directory connector with a [Verified](/docs/connectors/verification#verified) listing | Only when the listing allows the site's origin |
| Directory connector with a [Community](/docs/connectors/verification#community) listing | Never. Claude blocks the origin. |
| Custom connector | Only after the user allows the origin in a conversation. Available to a [limited set of organizations](#availability-of-embedded-sites-for-custom-connectors), and not in every conversation. |
| Local server | Never. Claude blocks the origin. A server on your own machine that Claude reaches through a [tunnel URL](/docs/connectors/building/testing#test-a-local-server) is a custom connector. |

### Allowed origins in a directory connector

For a directory connector, the Verified listing has to allow each origin. If you [declare a new origin](#declare-the-origins-that-a-view-embeds), it can't load until the listing allows it as well. For how a listing becomes Verified, see [Connector verification](/docs/connectors/verification#list-your-own-connector).

When Claude blocks an origin for a directory connector, the view opens and the `<iframe>` doesn't show the site. Claude shows no message, so [show a fallback in the view](#read-the-allowed-origins-in-the-view).

### Allowed origins in a custom connector

Where embedded sites are available for custom connectors, Claude lists the origins that you declare for the view and asks the user to allow them. That request can also warn the user that Anthropic hasn't reviewed the connector or the websites, and the user can still allow them. Under a Verified listing that allows the origins, users get no such warning.

For embedded sites, a connector counts as custom when a user added it by URL and its address matches no directory listing. Check these details of your connector:

* **Characters in the path**: use a lower-case path without `%`, `;`, or `//`. If the path contains a capital letter or one of those characters, the connector doesn't count as custom, and Claude blocks its origins.
* **Query string**: Claude ignores the query string when it matches an address to a listing, so a different query string doesn't make a connector custom. To test a new build of a listed connector, serve the build at its own address.
* **Server URL that matches a listing**: Claude treats the connector as that directory connector. If the listing is a [Community](/docs/connectors/verification#community) listing, Claude blocks the site, even if it loaded while you tested.
* **Connector added many months ago**: the connector may not count as custom. If Claude doesn't ask you to allow the origins, remove the connector and add it again.
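
You can check the path and query-string details before you add the connector. This is a minimal sketch, not Claude's matching logic, and both function names are hypothetical.

```typescript
/** Hypothetical helper: lists path problems that stop a connector from counting as custom. */
function customPathProblems(serverUrl: string): string[] {
  // URL parsing keeps the path's letter case and percent-encodes characters such as spaces.
  const path = new URL(serverUrl).pathname;
  const problems: string[] = [];
  if (/[A-Z]/.test(path)) problems.push("capital letter");
  for (const banned of ["%", ";", "//"]) {
    if (path.includes(banned)) problems.push(`contains ${banned}`);
  }
  return problems;
}

/** Hypothetical helper: true if two addresses are equal once the query string is ignored. */
function sameAddressIgnoringQuery(testUrl: string, listedUrl: string): boolean {
  const candidate = new URL(testUrl);
  const listed = new URL(listedUrl);
  // Claude doesn't use the query string when it matches an address to a listing.
  candidate.search = "";
  listed.search = "";
  return candidate.href === listed.href;
}
```

If `sameAddressIgnoringQuery` returns `true` for your test build and your listed server URL, serve the build at its own address.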

### Availability of embedded sites for custom connectors

For custom connectors, embedded sites are available to a limited set of organizations, and not in every conversation. Where they aren't available, expect this behavior:

* Claude blocks the origins, whatever the user allows
* Claude usually doesn't ask the user to allow the origins
* The view opens without the site

Keep a [fallback in the view](#read-the-allowed-origins-in-the-view) for these conversations.

To check your own organization, [test with a custom connector](#test-embedded-sites-with-a-custom-connector). You can't tell from your own organization's result what people in other organizations see.

## Declare the origins that a view embeds

On your server, declare each origin that you put in an `<iframe>` in the view:

1. Add one entry for each origin to [`_meta.ui.csp.frameDomains`](https://modelcontextprotocol.github.io/ext-apps/api/interfaces/app.McpUiResourceCsp.html#framedomains) on the view's `ui://` resource
2. Put `_meta` on the content item that your `resources/read` handler returns. The quickstart's [`resourceDomains` declaration](/docs/connectors/building/mcp-apps/quickstart#add-the-ui-to-the-tool) is in the same place.

This `_meta` object declares one origin:

```json
{
  "_meta": {
    "ui": {
      "csp": {
        "frameDomains": ["https://editor.example.com"]
      }
    }
  }
}
```

Put the `_meta.ui` fields `csp`, `domain`, and `permissions` together on the content item. If you set `_meta.ui` on the content item, Claude ignores `_meta.ui` on the `resources/list` entry.
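
The following sketch shows where `_meta` sits in the value that a `resources/read` handler returns, with the three fields together. The function name, the empty `permissions` object, and the host names are assumptions; replace them with your own values.

```typescript
/** Hypothetical builder for the result of a `resources/read` handler. */
function readEditorView(uri: string, html: string) {
  return {
    contents: [
      {
        uri,
        // The MIME type that an MCP App resource must have.
        mimeType: "text/html;profile=mcp-app",
        text: html,
        // `_meta` goes on the content item, with csp, domain, and permissions together.
        _meta: {
          ui: {
            csp: { frameDomains: ["https://editor.example.com"] },
            // Placeholder: use your connector's own sandbox host.
            domain: "c3d80a4ed901ee05b21755a88273b4a4.claudemcpcontent.com",
            // Assumption: this view requests no device features.
            permissions: {},
          },
        },
      },
    ],
  };
}
```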

### Accepted forms for a `frameDomains` entry

Write each entry as an `https` origin in one of three forms:

| Form | Example | What the entry matches |
| - | - | - |
| Exact origin | `https://editor.example.com` | That host on the default HTTPS port |
| Origin with a port | `https://editor.example.com:8443` | That host on that port |
| Subdomain wildcard | `https://*.example.com` | Hosts below `example.com`, at any depth |

Follow these rules when you write an entry:

* You can add a port to a wildcard entry, such as `https://*.example.com:8443`
* To embed `example.com` itself, add a separate `https://example.com` entry. A wildcard entry doesn't match that host.
* For a custom connector, declare each site with no wildcard
* Omit the path and the trailing slash
* Write an internationalized host name in its `xn--` form

If you write an entry in any other form, Claude treats it as undeclared and still applies the remaining entries.
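
Because a malformed entry counts as undeclared, it can help to check entries in your own build. This is a minimal sketch of the forms above, not Claude's parser. The function name is hypothetical.

```typescript
// One DNS label in ASCII. Internationalized names must already be in xn-- form.
const LABEL = "[A-Za-z0-9](?:[A-Za-z0-9-]*[A-Za-z0-9])?";

// https://, an optional "*." prefix, a host, and an optional port. No path or trailing slash.
const ENTRY = new RegExp(`^https://(\\*\\.)?${LABEL}(?:\\.${LABEL})*(?::\\d{1,5})?$`);

/** Hypothetical check that an entry has one of the accepted forms. */
function hasAcceptedForm(entry: string, kind: "directory" | "custom"): boolean {
  const match = ENTRY.exec(entry);
  if (match === null) return false;
  // A custom connector declares each site with no wildcard.
  const isWildcard = match[1] !== undefined;
  return !(kind === "custom" && isWildcard);
}
```

To get the `xn--` form of an exact origin, read the `origin` property of a parsed URL. For example, `new URL("https://bücher.example").origin` returns `https://xn--bcher-kva.example`.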

### Hosts that Claude refuses in `frameDomains`

Claude refuses some hosts in any form. Examples are:

* Anthropic's own domains
* IP addresses
* Private-network names, such as `app.internal`
* Wildcards over a suffix that unrelated parties share, such as `https://*.co.uk`
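
A rough check can catch these examples before you deploy. In this sketch, the function names are hypothetical and the three lists are assumed, partial samples, so a `null` result doesn't mean that Claude accepts the host.

```typescript
// Assumed, partial samples. Claude's own lists can be longer.
const ANTHROPIC_DOMAINS = ["anthropic.com", "claude.ai", "claude.com"];
const PRIVATE_SUFFIXES = ["internal", "local", "localhost"];
const SHARED_SUFFIXES = ["co.uk"];

function isAtOrBelow(host: string, domain: string): boolean {
  return host === domain || host.endsWith(`.${domain}`);
}

/** Hypothetical check: returns a likely reason for refusal, or null if none is known. */
function likelyRefusal(entry: string): string | null {
  const wildcard = entry.startsWith("https://*.");
  // Remove the "*." prefix so that the rest parses as a URL.
  const host = new URL(wildcard ? entry.replace("*.", "") : entry).hostname;
  if (ANTHROPIC_DOMAINS.some((d) => isAtOrBelow(host, d))) return "Anthropic domain";
  // URL parsing normalizes IPv4 to dotted decimal and keeps IPv6 in brackets.
  if (/^\d+\.\d+\.\d+\.\d+$/.test(host) || host.startsWith("[")) return "IP address";
  if (PRIVATE_SUFFIXES.some((s) => isAtOrBelow(host, s))) return "private-network name";
  if (wildcard && SHARED_SUFFIXES.includes(host)) return "wildcard over a shared suffix";
  return null;
}
```

For wider coverage of shared suffixes, you could replace `SHARED_SUFFIXES` with data from the Public Suffix List.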

### Wildcard entries in a directory connector

For a directory connector, compare your wildcard entry with the origins that the listing allows:

* **The listing has the same wildcard or a wider one**: your entry matches all the hosts below the domain
* **The listing is narrower**: your entry matches the listed origins that the wildcard includes
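
Both cases can be read as one rule: your entry matches an origin when the entry and the listing both cover it. This sketch models that rule with hypothetical function names, and it assumes that an entry without a port means the default HTTPS port.

```typescript
/** Hypothetical helper: true if an entry (exact or wildcard) covers an exact origin. */
function covers(entry: string, siteOrigin: string): boolean {
  const wildcard = entry.startsWith("https://*.");
  const base = new URL(wildcard ? entry.replace("*.", "") : entry);
  const site = new URL(siteOrigin);
  // The default HTTPS port parses as an empty string on both sides.
  if (site.protocol !== "https:" || site.port !== base.port) return false;
  // A wildcard matches hosts below the domain at any depth, but not the domain itself.
  return wildcard ? site.hostname.endsWith(`.${base.hostname}`) : site.hostname === base.hostname;
}

/** Hypothetical model: the declared entry is limited to what the listing allows. */
function entryMatches(declared: string, listing: string[], siteOrigin: string): boolean {
  return covers(declared, siteOrigin) && listing.some((allowed) => covers(allowed, siteOrigin));
}
```

For example, if you declare `https://*.example.com` and the listing allows only `https://editor.example.com`, the entry matches the editor host and doesn't match `https://docs.example.com`.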

## Read the allowed origins in the view

To see which origins Claude allowed for a view, read [`app.getHostCapabilities()?.sandbox?.csp?.frameDomains`](https://modelcontextprotocol.github.io/ext-apps/api/classes/app.App.html#gethostcapabilities) in the view's script after `app.connect()` resolves.

Choose what the view shows from the list that you read:

* **The list is empty, or it doesn't cover your site's origin**: show a fallback, such as a button that sends [`ui/open-link`](/docs/connectors/building/mcp-apps/external-links)
* **The list is missing**: Claude hasn't reported what it allowed. Load the `<iframe>`, and keep the fallback on screen.
* **The list covers your site's origin**: load the `<iframe>`, and keep the fallback on screen. The site also has to [let Claude frame it](#allow-claude-to-frame-your-site).
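
The fallback appears in all three cases, so the only decision is whether to load the `<iframe>`. This is a minimal sketch with hypothetical function names. It assumes that the reported entries use the same forms as declared entries.

```typescript
/** Hypothetical helper: true if a reported entry covers the site's exact origin. */
function entryCovers(entry: string, siteOrigin: string): boolean {
  const wildcard = entry.startsWith("https://*.");
  const base = new URL(wildcard ? entry.replace("*.", "") : entry);
  const site = new URL(siteOrigin);
  if (site.protocol !== base.protocol || site.port !== base.port) return false;
  return wildcard ? site.hostname.endsWith(`.${base.hostname}`) : site.hostname === base.hostname;
}

/** Hypothetical decision: load the frame or not. Show the fallback either way. */
function shouldLoadFrame(reported: string[] | undefined, siteOrigin: string): boolean {
  // A missing list means that Claude hasn't reported what it allowed, so try the frame.
  if (reported === undefined) return true;
  // An empty list makes `some` return false, so only the fallback shows.
  return reported.some((entry) => entryCovers(entry, siteOrigin));
}
```

After `app.connect()` resolves, pass `app.getHostCapabilities()?.sandbox?.csp?.frameDomains` as the first argument. Don't default a missing list to `[]`, because the two cases call for different behavior.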

Don't treat your declaration as a limit on what a view can embed. The reported list can include origins that the listing allows and that you didn't declare for the view.

Declare every origin that you embed anyway, because Claude can restrict a view to the origins that you declare for it.

## Allow Claude to frame your site

If your site restricts which pages can frame it, allow two origins in its response header: `https://claude.ai` and your connector's sandbox host.

The sandbox host serves the view and is a subdomain of `claudemcpcontent.com`. To allow both origins:

1. On your server, set `ui.domain` on the view's `ui://` resource. Without `ui.domain`, the sandbox host differs between conversations. To compute the value, see [Set `ui.domain` for Claude](/docs/connectors/building/mcp-apps/getting-started#set-ui-domain-for-claude).
2. On your site, add both origins to the `frame-ancestors` directive of the `Content-Security-Policy` header

This response header from the site allows both origins. Replace `c3d80a4ed901ee05b21755a88273b4a4.claudemcpcontent.com` with your connector's own sandbox host:

```text
Content-Security-Policy: frame-ancestors https://c3d80a4ed901ee05b21755a88273b4a4.claudemcpcontent.com https://claude.ai
```

The site can render in the view once the [`frameDomains` list that Claude reports to the view](#read-the-allowed-origins-in-the-view) covers the site's origin.

Browsers test `frame-ancestors` against every frame above the site, so the site doesn't load if either entry is missing.
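
To keep both entries together, you can build the directive in one place. In this sketch, the function names are hypothetical, the single-label host pattern is an assumption, and `HeaderSink` stands in for your server's response object.

```typescript
// Stand-in for a response object with a `setHeader` method, such as the one in Node.js.
interface HeaderSink {
  setHeader(headerName: string, value: string): unknown;
}

/** Hypothetical builder for the frame-ancestors directive. */
function frameAncestorsPolicy(sandboxHost: string): string {
  // Assumption: the host is one label below claudemcpcontent.com. This also rejects wildcards.
  if (!/^[a-z0-9-]+\.claudemcpcontent\.com$/.test(sandboxHost)) {
    throw new Error(`Expected an exact sandbox host, got: ${sandboxHost}`);
  }
  return `frame-ancestors https://${sandboxHost} https://claude.ai`;
}

/** Hypothetical helper: sets the header, replacing any policy already on the response. */
function allowClaudeFraming(response: HeaderSink, sandboxHost: string): void {
  response.setHeader("Content-Security-Policy", frameAncestorsPolicy(sandboxHost));
}
```

If your site already sends a policy, add the directive to that policy instead of replacing it. Send the directive in the response header, because browsers ignore `frame-ancestors` in a `<meta>` element.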

> [!WARNING]
>
> List only the exact sandbox host. If you list a wildcard such as `https://*.claudemcpcontent.com`, the MCP Apps of other connectors can frame your site.

## Test embedded sites with a custom connector

To try a site before your connector has a listing, add your server to Claude as a custom connector.

For custom connectors, embedded sites are available to a [limited set of organizations](#availability-of-embedded-sites-for-custom-connectors), and not in every conversation. To run the test:

1. [Declare the origin](#declare-the-origins-that-a-view-embeds)
2. [Allow Claude to frame your site](#allow-claude-to-frame-your-site). [Compute the sandbox host](/docs/connectors/building/mcp-apps/getting-started#set-ui-domain-for-claude) for the address that you test with, because the host derives from the server URL.
3. [Add your server to Claude as a custom connector](/docs/connectors/building/testing#test-in-claude-as-a-custom-connector)
4. In Claude on the web, start a conversation with the [unified Claude experience](https://support.claude.com/en/articles/16761823-claude-cowork-and-chat-are-one-claude), which combines chat and Cowork. If the message box offers a choice of **Chat** or **Cowork**, your account doesn't have it.
5. Ask Claude to open the view, and name your connector in the message
6. Allow the origins. Claude lists them in one of these places:
   * In the approval request for the tool that opens the view.
   * In a review that you open from a line beside the view. Use the review if no approval request lists them.
7. Confirm that the site renders in the view

After you allow the origins, each one appears in `app.getHostCapabilities()?.sandbox?.csp?.frameDomains`. A view that opened before you allowed them receives an empty list.

On Team and Enterprise plans, an Owner or Primary Owner controls the unified Claude experience with the **Chat and Cowork unified** setting in [**Organization settings > Capabilities**](https://claude.ai/admin-settings/capabilities).

### Check whether your organization has access to embedded sites

To see whether embedded sites are available for custom connectors where the view opened, read the [console line that names `frameDomains`](#console-line-names-framedomains).

After you follow the [test steps](#test-embedded-sites-with-a-custom-connector), your organization may not have access if all of these are true:

* Your connector [counts as custom](#allowed-origins-in-a-custom-connector)
* Claude didn't ask about the origins, in the approval request or beside the view
* The view opens without the site

### Limits on origins in a custom connector

These limits apply to the origins that you declare for a custom connector:

* **All or none**: the view receives every origin that you declare in an accepted form, or none of them
* **Repeated requests**: expect Claude to ask again, for example in a new conversation, or when you declare an origin that the user hasn't seen listed. Keep the list of origins short and stable.
* **Claude's own check of the origins**: if the origins don't pass the check, the view doesn't open, and Claude shows a message in its place. One refused origin is enough to stop the whole view from opening, so delete that origin from `frameDomains`.

## Design your site for the iframe sandbox

An embedded site inherits the sandbox of the view around it, and the browser treats the site as a third-party frame. Plan for these limits:

* **Pop-ups and new tabs**: `window.open()` and `target="_blank"` links don't open. To open a link:
  1. Post a message from the site to the view.
  2. In the view's script, verify `event.origin` before you send [`ui/open-link`](/docs/connectors/building/mcp-apps/external-links).
* **Dialogs**: `alert()`, `prompt()`, and `print()` have no effect. `confirm()` returns `false`. Build dialogs into the page.
* **Downloads**: a link to a file doesn't download the file
* **Navigation**: the site can navigate its own frame and submit forms to its own origin. The site can't navigate the Claude page.
* **Redirects**: for a redirect in the frame, the destination and each origin that the redirect passes through must be origins that Claude allows
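
The two steps for opening a link can be sketched as a message relay in the view's script. The `open-link` message shape and the function names are hypothetical, and `openLink` stands in for your code that sends `ui/open-link`.

```typescript
// The parts of a browser MessageEvent that the relay reads.
type FrameMessage = { origin: string; data: unknown };

/** Hypothetical relay: forwards link requests from the embedded site only. */
function createLinkRelay(siteOrigin: string, openLink: (url: string) => void) {
  return (event: FrameMessage): void => {
    // Ignore messages from any other origin.
    if (event.origin !== siteOrigin) return;
    if (typeof event.data !== "object" || event.data === null) return;
    const { type, url } = event.data as { type?: unknown; url?: unknown };
    // Assumption: the site sends { type: "open-link", url } and links use https.
    if (type !== "open-link" || typeof url !== "string") return;
    if (!url.startsWith("https://")) return;
    openLink(url);
  };
}
```

In the view, register the relay with `window.addEventListener("message", relay)`. On the site, call `window.parent.postMessage()` with the message, and set the target origin to `https://` followed by your sandbox host.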

A connector's views load from the connector's own sandbox host under `claudemcpcontent.com`. If you don't set [`ui.domain`](/docs/connectors/building/mcp-apps/getting-started#set-ui-domain-for-claude), each conversation has a different host. If you set it, conversations can share one host, but don't depend on a shared host in every conversation.

### Sessions and cookies in an embedded site

Claude passes no session to the site, and a call to `document.requestStorageAccess()` is rejected. To keep a session inside the frame:

* Set [`ui.domain`](/docs/connectors/building/mcp-apps/getting-started#set-ui-domain-for-claude) on the view's `ui://` resource. The site can then use `localStorage` in the frame, and it can use cookies in browsers that allow them in embedded sites.
* Set the session cookie's attributes to `SameSite=None; Secure; Partitioned`
* Don't depend on a session from another tab
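
This sketch builds a `Set-Cookie` value with the three attributes above. The function name, the cookie name, and the extra `Path`, `Max-Age`, and `HttpOnly` attributes are assumptions.

```typescript
/** Hypothetical builder for the value of a Set-Cookie header. */
function sessionCookie(sessionId: string, maxAgeSeconds: number): string {
  return [
    // The __Host- prefix requires Secure, Path=/, and no Domain attribute.
    `__Host-session=${encodeURIComponent(sessionId)}`,
    "Path=/",
    `Max-Age=${maxAgeSeconds}`,
    "HttpOnly", // Keeps the cookie away from page scripts.
    "SameSite=None", // Lets the browser send the cookie in a cross-site frame.
    "Secure",
    "Partitioned", // Stores the cookie separately for each top-level site.
  ].join("; ");
}
```

A partitioned cookie set in the frame is separate from the cookie that your site sets in its own tab.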

To protect a signed-in user's data, do all of these on your site's server:

* Send a [`frame-ancestors` directive](#allow-claude-to-frame-your-site) to restrict which pages can frame your site
* Accept a request that relies on the session cookie to change data or open a WebSocket only if its `Origin` header is your site's own origin
* Refuse a request that relies on the session cookie if its `Sec-Fetch-Site` header is `cross-site`, unless `Sec-Fetch-Mode` is `navigate` or `Origin` is your site's own origin
* Return `Cache-Control: no-store` with each response that contains the user's data, including scripts and style sheets
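
The `Origin` and `Sec-Fetch-Site` rules can be sketched as one check that runs before any handler that relies on the session cookie. The names are hypothetical. The sketch assumes lower-case header names and that `GET`, `HEAD`, and `OPTIONS` requests never change data on your site.

```typescript
// Stand-in for your server's request object, with lower-case header names.
type CookieRequest = { method: string; headers: Record<string, string | undefined> };

// Assumption: these methods never change data on your site.
const READ_ONLY_METHODS = ["GET", "HEAD", "OPTIONS"];

/** Hypothetical check for a request that relies on the session cookie. */
function allowCookieRequest(request: CookieRequest, siteOrigin: string): boolean {
  const { headers } = request;
  const fromOwnOrigin = headers["origin"] === siteOrigin;
  const changesData = !READ_ONLY_METHODS.includes(request.method.toUpperCase());
  const opensWebSocket = headers["upgrade"]?.toLowerCase() === "websocket";

  // Writes and WebSocket handshakes need the site's own Origin header.
  if ((changesData || opensWebSocket) && !fromOwnOrigin) return false;

  // Cross-site requests pass only as navigations or with the site's own Origin header.
  if (headers["sec-fetch-site"] === "cross-site") {
    return headers["sec-fetch-mode"] === "navigate" || fromOwnOrigin;
  }
  return true;
}
```

The exception for `navigate` lets the view load your page into the `<iframe>`, which is a cross-site navigation.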

### Sign a user in to an embedded site

To sign a user in, pass a token from your server to the site through the view:

1. On your server, add a tool that returns a short-lived, single-use token
2. Set the tool's `_meta.ui.visibility` to `["app"]`, which tells clients not to offer the tool to the model
3. In the view's script, call the tool with [`app.callServerTool()`](https://modelcontextprotocol.github.io/ext-apps/api/classes/app.App.html#callservertool)
4. From the view, send the token to the frame with `postMessage`, and set the target origin to the site's exact origin
5. On the site, verify that the message's `event.origin` is `https://` followed by your connector's [sandbox host](#allow-claude-to-frame-your-site)
6. Send the token from the site to your server, which exchanges it for a session only if the request's `Origin` header is your site's own origin
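
Steps 3 to 5 can be sketched as one function for the view and one for the site. The tool name `create_embed_token`, the `token` field in `structuredContent`, and the `sign-in` message shape are hypothetical. The interfaces are stand-ins that describe only the parts of `app` and the frame's window that the sketch uses.

```typescript
// Assumed subset of the `app` object.
interface ToolCaller {
  callServerTool(params: {
    name: string;
    arguments?: Record<string, unknown>;
  }): Promise<{ structuredContent?: Record<string, unknown> }>;
}

// Subset of the frame's window (`iframe.contentWindow`).
interface MessageTarget {
  postMessage(message: unknown, targetOrigin: string): void;
}

/** In the view: fetch a token and send it to the site's exact origin. */
async function sendToken(app: ToolCaller, frame: MessageTarget, siteOrigin: string): Promise<void> {
  // Hypothetical tool that returns { token } as structured content.
  const result = await app.callServerTool({ name: "create_embed_token", arguments: {} });
  const token = result.structuredContent?.token;
  if (typeof token !== "string") throw new Error("The tool returned no token");
  // An exact target origin stops delivery if the frame shows a different origin.
  frame.postMessage({ type: "sign-in", token }, siteOrigin);
}

/** On the site: return the token only if the message came from the sandbox host. */
function readToken(event: { origin: string; data: unknown }, sandboxHost: string): string | null {
  if (event.origin !== `https://${sandboxHost}`) return null;
  if (typeof event.data !== "object" || event.data === null) return null;
  const { type, token } = event.data as { type?: unknown; token?: unknown };
  return type === "sign-in" && typeof token === "string" ? token : null;
}
```

Call `sendToken` after the site has registered its `message` listener, for example when the site posts a message to say that it's ready.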

> [!WARNING]
>
> Don't rely on `visibility` to keep the token secret, in any client. A client can still let the model call the tool. The token can then enter the conversation, and anyone who gets it from there can exchange it for a session until it expires.

If your sign-in pages [can be framed](#allow-claude-to-frame-your-site), you can show a sign-in form inside the frame instead, so that no token passes through a tool.
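
If you use the token flow, steps 1 and 6 need a store that issues short-lived tokens and accepts each one once. This is a minimal in-memory sketch for a single Node.js process. The function names and the 60-second lifetime are assumptions.

```typescript
import { randomBytes } from "node:crypto";

// Assumption: 60 seconds is long enough for the view to pass the token to the site.
const TOKEN_TTL_MS = 60_000;

// In memory for illustration. Several server processes need a shared store.
const pendingTokens = new Map<string, { userId: string; expiresAt: number }>();

/** Hypothetical body of the token tool (step 1). */
function issueToken(userId: string, now: number = Date.now()): string {
  const token = randomBytes(32).toString("base64url");
  pendingTokens.set(token, { userId, expiresAt: now + TOKEN_TTL_MS });
  return token;
}

/** Hypothetical exchange (step 6): returns the user ID to start a session for, or null. */
function redeemToken(
  token: string,
  requestOrigin: string | undefined,
  siteOrigin: string,
  now: number = Date.now(),
): string | null {
  if (requestOrigin !== siteOrigin) return null;
  const entry = pendingTokens.get(token);
  // Delete on first use so that the token works only once.
  pendingTokens.delete(token);
  if (entry === undefined || entry.expiresAt <= now) return null;
  return entry.userId;
}
```

A client outside a browser can set any `Origin` header, so the short lifetime and single use are what limit the damage from a leaked token.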

## Device features in views that embed sites

When Claude allows an origin for a view, the view can't use the camera, the microphone, location, or clipboard write. The sites that the view embeds can't use them either. The view loses these features even if you request them in `_meta.ui.permissions`.

Plan for other views to lose the same features, including views that embed nothing:

* **Directory connector**: the connector's other views, when the listing allows an origin
* **Custom connector**: every view of the connector

To see which features Claude granted a view, read `app.getHostCapabilities()?.sandbox?.permissions` in the view's script after `app.connect()` resolves. Each key is a granted feature. Claude on mobile doesn't report these features.
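
Because a missing report doesn't tell you whether a feature works, treat it as a third state. In this sketch, the function name is hypothetical.

```typescript
type FeatureState = "granted" | "unavailable" | "unknown";

/** Hypothetical helper that reads the reported permissions object. */
function featureState(
  permissions: Record<string, unknown> | undefined,
  feature: string,
): FeatureState {
  // No report: the view can't tell either way.
  if (permissions === undefined) return "unknown";
  // Each key in the report is a granted feature.
  return Object.keys(permissions).includes(feature) ? "granted" : "unavailable";
}
```

For example, hide a camera button when the state is `unavailable`, and handle a failed camera request when the state is `unknown`. On mobile, call the browser API, such as `getUserMedia()`, without checking this field, and handle a refusal.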

Also plan for `Element.requestFullscreen()` to fail, in views and in embedded sites. Don't depend on a video player's full-screen button.

## Debug an embedded site that fails to load

When a view opens without its site, open the browser's developer console on the Claude page and match the message to its cause. In a Claude app, open the console from the [developer tools](/docs/connectors/building/mcp-apps/troubleshooting#open-developer-tools).

### Content Security Policy error names `frame-src`

Claude didn't allow the origin for this view, and your site receives no request. Check each of these:

* The entry has an [accepted form](#accepted-forms-for-a-framedomains-entry)
* The `_meta` object is [on the content item](#declare-the-origins-that-a-view-embeds)
* Claude [allows origins for your kind of connector](#where-embedded-sites-load)

### Content Security Policy error names `frame-ancestors`

Your site's header doesn't include the sandbox host or `https://claude.ai`, or the view has no fixed sandbox host. Follow the steps in [Allow Claude to frame your site](#allow-claude-to-frame-your-site).

### Console error names `X-Frame-Options`

Your site sends `DENY` or `SAMEORIGIN` in `X-Frame-Options`, and it sends no `frame-ancestors` directive. Send a [`frame-ancestors` directive](#allow-claude-to-frame-your-site) that lists the sandbox host and `https://claude.ai`. When a browser receives both headers, it obeys `frame-ancestors`.
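
You can check your site's response headers for both framing errors without opening Claude. This sketch has a hypothetical function name, assumes one policy in the header, and compares sources as exact strings, so it's simpler than a browser's matching.

```typescript
/** Hypothetical check: lists reasons that the headers would stop Claude from framing the site. */
function framingProblems(
  csp: string | null,
  xFrameOptions: string | null,
  sandboxHost: string,
): string[] {
  // Split the policy into directives, then each directive into its name and sources.
  const directive = (csp ?? "")
    .split(";")
    .map((part) => part.trim().split(/\s+/))
    .find((tokens) => tokens[0].toLowerCase() === "frame-ancestors");

  if (directive === undefined) {
    // X-Frame-Options applies only when there is no frame-ancestors directive.
    const value = (xFrameOptions ?? "").trim().toUpperCase();
    return value === "DENY" || value === "SAMEORIGIN" ? [`X-Frame-Options is ${value}`] : [];
  }

  return [`https://${sandboxHost}`, "https://claude.ai"]
    .filter((required) => !directive.includes(required))
    .map((missing) => `frame-ancestors is missing ${missing}`);
}
```

In a server-side script, fetch the page that you embed and pass `response.headers.get("content-security-policy")` and `response.headers.get("x-frame-options")`.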

### Console line names `frameDomains`

Look for a console line that begins with `[mcp-ext-apps-host]` and names `frameDomains`. In that line, Claude reports what it did with the origins that you declared. If the console has no such line, don't conclude that Claude allowed the origin.

For a custom connector, use the wording of the line to identify your case:

* `was opened without the sites its resource declares`: embedded sites are available for the connector in that conversation. Either the origins weren't allowed, or they didn't pass Claude's own check.
* `Not among the sites that Claude allows this connector to show`: embedded sites aren't available for custom connectors where the view opened, or the connector [doesn't count as custom](#allowed-origins-in-a-custom-connector)

Ignore errors such as `Unrecognized Content-Security-Policy directive 'webrtc'.`, which come from Claude's own frames.

## Next steps

* [Show your MCP App in the side panel or full screen](/docs/connectors/building/mcp-apps/display-modes): give the embedded site more room than the conversation offers
* [Design guidelines](/docs/connectors/building/mcp-apps/design-guidelines#content-security-policy): declare the other `_meta.ui.csp` fields, for the requests and assets that the view itself loads