# Let people open your MCP App without asking Claude
Source: https://claude.com/docs/connectors/building/mcp-apps/entry-points

Mark a tool as a global entry point so people can open your MCP App from the Artifacts page in Claude, and check why it might not appear.

A global entry point is a mark on one of your connector's tools. After you mark a tool, Claude can list your MCP App on the [**Artifacts**](https://claude.ai/artifacts) page. People open the app from that page without asking Claude for it, and they can pin it to the sidebar.

This page is for developers of a remote connector whose MCP App already renders in Claude. Check which organizations, connectors, and users can use entry points before you build:

* **Organizations**: [check whether your organization has access](#check-whether-your-organization-has-access-to-entry-points)
* **Connectors**: [Verified](/docs/connectors/verification#verified) directory connectors and [custom connectors](/docs/connectors/verification#custom) can have entry points. Connectors installed from a Community listing can't.
* **Users**: a user needs the unified Claude experience, which combines chat and Cowork

Outside these limits, people open your app by asking Claude for it in a conversation.

> [!NOTE]
>
> If your MCP App doesn't render in Claude yet, start with [Get started with MCP Apps](/docs/connectors/building/mcp-apps/getting-started).

## Mark a tool as a global entry point

To mark a tool, change its `_meta` on your server:

1. Add the `openai/ui` key
2. Set the key to an object whose `entrypoints` list contains `{ "type": "global" }`
3. Keep `ui.resourceUri` in `_meta` as well

This example shows a marked tool as it appears in your server's `tools/list` result:

```json
{
  "name": "open_studio",
  "title": "Example Studio",
  "description": "Open Example Studio.",
  "inputSchema": { "type": "object" },
  "_meta": {
    "ui": { "resourceUri": "ui://example/home" },
    "openai/ui": { "entrypoints": [{ "type": "global" }] }
  }
}
```

If you use the MCP Apps SDK, pass the same `_meta` object to [`registerAppTool()`](https://modelcontextprotocol.github.io/ext-apps/api/functions/server-helpers.registerAppTool.html).

You can mark several tools, and Claude can list one app for each marked tool.
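
If you mark several tools, one option is to build `_meta` in a single place so that `ui.resourceUri` and the `openai/ui` key always stay together. This minimal sketch does that. The `globalEntryPointMeta` helper, the simplified `ToolDefinition` type, the `open_library` tool, and `ui://example/library` are hypothetical.

```typescript
// Simplified, assumed shape of a tools/list entry; only the fields used here are typed.
interface ToolDefinition {
  name: string;
  title: string;
  description: string;
  inputSchema: { type: "object" };
  _meta: Record<string, unknown>;
}

// Hypothetical helper: returns the _meta object for a global entry point.
function globalEntryPointMeta(resourceUri: string) {
  return {
    ui: { resourceUri }, // the view to render
    "openai/ui": { entrypoints: [{ type: "global" }] }, // the entry point mark
  };
}

const markedTools: ToolDefinition[] = [
  {
    name: "open_studio",
    title: "Example Studio",
    description: "Open Example Studio.",
    inputSchema: { type: "object" },
    _meta: globalEntryPointMeta("ui://example/home"),
  },
  {
    // Hypothetical second tool with its own view.
    name: "open_library",
    title: "Example Library",
    description: "Open Example Library.",
    inputSchema: { type: "object" },
    _meta: globalEntryPointMeta("ui://example/library"),
  },
];
```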

### Confirm that Claude lists your app

To test the mark, follow these steps:

1. [Refresh the tools list](#refresh-the-tools-list-after-you-change-an-entry-point) for your connector
2. Open the [**Artifacts**](https://claude.ai/artifacts) page in Claude on the web

A listed app appears as its own tile, or in the page's **New** menu. If you mark many tools on one connector, some of its apps may not get a tile, even if they meet every condition.

If your app isn't listed, check the [conditions for showing an app](#conditions-for-showing-an-app-on-the-artifacts-page).

### Adapt a tool that declares entry points for another host

The `openai/ui` key comes from the OpenAI MCP extensions, so your tool may already declare it for a different host. If it does, check that the tool's `_meta` also has `ui.resourceUri`, which Claude needs.
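
To find tools that need this change, you could scan the `tools` array from your `tools/list` result. This is a minimal sketch: the `toolsMissingResourceUri` helper, the simplified `ListedTool` type, and the `open_reports` and `search_files` tools are hypothetical.

```typescript
// Simplified, assumed shape: only the fields this check reads.
interface ListedTool {
  name: string;
  _meta?: {
    ui?: { resourceUri?: string };
    "openai/ui"?: unknown;
  };
}

// Hypothetical helper: returns the names of tools that declare openai/ui
// but have no ui.resourceUri.
function toolsMissingResourceUri(tools: ListedTool[]): string[] {
  return tools
    .filter((tool) => tool._meta?.["openai/ui"] !== undefined)
    .filter((tool) => !tool._meta?.ui?.resourceUri)
    .map((tool) => tool.name);
}

const entrypoints = [{ type: "global" }];
const needsFix = toolsMissingResourceUri([
  {
    name: "open_studio",
    _meta: { ui: { resourceUri: "ui://example/home" }, "openai/ui": { entrypoints } },
  },
  // Hypothetical tool that was marked for another host only.
  { name: "open_reports", _meta: { "openai/ui": { entrypoints } } },
  // Hypothetical tool with no entry point, so the check skips it.
  { name: "search_files" },
]);

console.log(needsFix); // only "open_reports" is reported
```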

## Design the view that people open from an entry point

A view is one rendered instance of your app's UI in Claude. When a user opens your app from an entry point, the view starts with no request from the user and no existing conversation.

* **Arguments**: make every input optional and show a useful starting state when the arguments are `{}`.
  * Claude can choose a value for an optional input, so don't treat a value as proof of the user's choice.
* **Conversation**: on the web, the app opens in a new conversation each time a user opens it from an entry point
* **Icon**: Claude can show an [icon that you declare](/docs/connectors/building/mcp-apps/design-guidelines#declare-an-app-icon-for-claude) on the app's tile and over the open view
* **Display mode**: on the web, Claude shows the view full screen when the view supports `fullscreen`, so include `fullscreen` if you declare [`availableDisplayModes`](/docs/connectors/building/mcp-apps/design-guidelines#declare-supported-display-modes).
  * Without `fullscreen`, the view appears in the conversation.
* **Approval**: Claude can ask the user for approval before the view opens, so don't count on the view being the first thing that the user sees. Whether it asks can depend on the [tool's permission](/docs/connectors/getting-started#manage-or-disconnect-a-connector), such as **Needs approval**, and on the conversation's permission setting.
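
The argument guidance above can be sketched as a schema with no required inputs and a function that picks a starting state. The `projectId` input, the `startingState` function, and the screen names are hypothetical, and your app's own state model will likely differ.

```typescript
// No "required" list, so {} is a valid set of arguments.
const studioInputSchema = {
  type: "object",
  properties: {
    projectId: { type: "string" }, // hypothetical optional input
  },
};

interface StudioArgs {
  projectId?: string;
}

// Hypothetical view states.
type StartState =
  | { screen: "home" }
  | { screen: "project"; projectId: string; confirmedByUser: boolean };

// Hypothetical helper: maps tool arguments to the view's first screen.
function startingState(args: StudioArgs): StartState {
  if (!args.projectId) {
    // Empty arguments: show a useful default instead of an error.
    return { screen: "home" };
  }
  // Claude may have chosen this value, so mark it as unconfirmed.
  return { screen: "project", projectId: args.projectId, confirmedByUser: false };
}

console.log(JSON.stringify(startingState({}))); // {"screen":"home"}
```

Tracking `confirmedByUser` separately lets the view show the suggested project while it waits for the user to confirm before any action that depends on that choice.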

### Set the title, name, and description of the marked tool

* **`title`**: set a `title`, because Claude displays it with the connector's name. Use 60 characters or fewer, and leave out Claude's name and Anthropic's name.
* **`name`**: don't put two underscores in a row, two dots in a row, or a dot next to an underscore in the `name`. With any of these, Claude lists the app, but opening it from the entry point can fail.
* **`description`**: write it for conversations too, because Claude can also call the same tool in a conversation where the connector is turned on
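
The `title` and `name` rules above are easy to check in a test. This minimal sketch uses a hypothetical `lintEntryPointTool` helper. It assumes that JavaScript's string `length` is close enough to how the 60-character limit is counted, and that a case-insensitive match is the right way to look for the two names.

```typescript
// Hypothetical helper: returns one message per broken rule.
function lintEntryPointTool(tool: { name: string; title?: string }): string[] {
  const problems: string[] = [];

  if (!tool.title) {
    problems.push("title is missing");
  } else {
    // Assumption: string length approximates the 60-character limit.
    if (tool.title.length > 60) problems.push("title is longer than 60 characters");
    // Assumption: match the names in any letter case.
    if (/claude|anthropic/i.test(tool.title)) {
      problems.push("title mentions Claude or Anthropic");
    }
  }

  // Matches "__", "..", "._", or "_." anywhere in the name.
  if (/__|\.\.|\._|_\./.test(tool.name)) {
    problems.push("name has adjacent underscores or dots");
  }

  return problems;
}

// The example tool from this page passes, so the result has no messages.
console.log(lintEntryPointTool({ name: "open_studio", title: "Example Studio" }));
// A hypothetical tool that breaks one title rule and the name rule.
console.log(lintEntryPointTool({ name: "open__studio", title: "Claude Studio" }));
```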

## Refresh the tools list after you change an entry point

After you add or edit an entry point, the change can take up to about two hours to appear, even after you reload the page.

To see the change immediately, refresh the tools list:

1. Go to [your connectors](https://claude.ai/customize/connectors/yours) and select your connector
2. Open the three-dot menu and click **Refresh tools list**

Refreshing updates the list for your own account only. Other people may still have to wait for the change to appear.

## Conditions for showing an app on the Artifacts page

Claude shows no error when it doesn't list your app on the [**Artifacts**](https://claude.ai/artifacts) page. If your app isn't listed, [refresh the tools list](#refresh-the-tools-list-after-you-change-an-entry-point) first, then check each condition.

In your server's `tools/list` result, check the `_meta` of the tool that you marked:

* **Entry point**: `_meta["openai/ui"].entrypoints` contains `{ "type": "global" }`
* **View**: `_meta.ui.resourceUri` points to a `ui://` resource
* **Visible to Claude**: `_meta.ui.visibility` is omitted or contains `model`, so that Claude can call the tool
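
These three `_meta` checks can be sketched as a function that reports which ones fail. The `failedMetaConditions` helper and the simplified `EntryPointMeta` type are hypothetical. The **View** check only tests the `ui://` prefix, so it doesn't confirm that your server serves the resource.

```typescript
// Simplified, assumed shape of a marked tool's _meta.
interface EntryPointMeta {
  ui?: { resourceUri?: string; visibility?: string[] };
  "openai/ui"?: { entrypoints?: { type: string }[] };
}

// Hypothetical helper: returns the labels of the conditions that fail.
function failedMetaConditions(meta: EntryPointMeta): string[] {
  const failed: string[] = [];

  const entries = meta["openai/ui"]?.entrypoints ?? [];
  if (!entries.some((entry) => entry.type === "global")) failed.push("Entry point");

  // Tests the URI scheme only.
  if (!/^ui:\/\//.test(meta.ui?.resourceUri ?? "")) failed.push("View");

  // An omitted visibility passes; a declared one must contain "model".
  const visibility = meta.ui?.visibility;
  if (visibility !== undefined && !visibility.some((value) => value === "model")) {
    failed.push("Visible to Claude");
  }

  return failed;
}

// The _meta from the example on this page passes all three checks.
const failures = failedMetaConditions({
  ui: { resourceUri: "ui://example/home" },
  "openai/ui": { entrypoints: [{ type: "global" }] },
});
console.log(failures.length); // 0
```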

Check the tool's connector:

* **Remote**: the connector is remote, not a local server
* **Verified or custom**: the connector has the Verified label in the directory, or it's a [custom connector](/docs/connectors/verification#custom).
  * If a user installs the connector from a Community listing, Claude doesn't show its apps on the **Artifacts** page or in the sidebar, including pinned apps.
  * For what each label means, see [Connector verification](/docs/connectors/verification#connector-labels).

For each user, including you while you test, check the account and the organization:

* **Unified Claude experience**: the user has the [unified experience](https://support.claude.com/en/articles/16761823-claude-cowork-and-chat-are-one-claude), which combines chat and Cowork.
  * If the message box offers a choice of **Chat** or **Cowork**, the account doesn't have it.
  * On Team and Enterprise plans, an Owner or Primary Owner controls it with the **Chat and Cowork unified** setting in [**Organization settings > Capabilities**](https://claude.ai/admin-settings/capabilities).
* **Connected**: the user has connected the connector
* **Turned on**: the user hasn't turned off the connector or set the tool to **Blocked**
* **Allowed by the organization**: on Team and Enterprise plans, the organization hasn't set the tool or the connector to **Blocked**
* **Organization access**: the user's organization [has access to entry points](#check-whether-your-organization-has-access-to-entry-points)

Claude can still list an app whose tool is set to **Needs approval**.
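
To see how the connector, user, and organization conditions combine, here is a rough model of the checklist. It isn't Claude's implementation, and no API on this page returns these values: the `ListingContext` fields, their values, and the `unmetListingConditions` helper are hypothetical, and you fill them in by hand.

```typescript
// Hypothetical record of what you observe for one user and one connector.
interface ListingContext {
  remote: boolean;
  connectorKind: "verified" | "custom" | "community";
  unifiedExperience: boolean;
  connected: boolean;
  connectorTurnedOn: boolean;
  userToolSetting: "allowed" | "needs-approval" | "blocked"; // assumed value names
  blockedByOrganization: boolean;
  organizationHasAccess: boolean;
}

// Hypothetical helper: returns the labels of the conditions that aren't met.
function unmetListingConditions(ctx: ListingContext): string[] {
  const checks: [string, boolean][] = [
    ["Remote", ctx.remote],
    ["Verified or custom", ctx.connectorKind !== "community"],
    ["Unified Claude experience", ctx.unifiedExperience],
    ["Connected", ctx.connected],
    // "needs-approval" passes; only "blocked" fails.
    ["Turned on", ctx.connectorTurnedOn && ctx.userToolSetting !== "blocked"],
    ["Allowed by the organization", !ctx.blockedByOrganization],
    ["Organization access", ctx.organizationHasAccess],
  ];
  return checks.filter(([, met]) => !met).map(([label]) => label);
}

const tester: ListingContext = {
  remote: true,
  connectorKind: "custom",
  unifiedExperience: true,
  connected: true,
  connectorTurnedOn: true,
  userToolSetting: "needs-approval",
  blockedByOrganization: false,
  organizationHasAccess: true,
};

console.log(unmetListingConditions(tester).length); // 0
// The same setup installed from a Community listing fails "Verified or custom".
console.log(unmetListingConditions({ ...tester, connectorKind: "community" }));
```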

### Check whether your organization has access to entry points

To check your own organization, follow these steps:

1. [Refresh the tools list](#refresh-the-tools-list-after-you-change-an-entry-point), then reload Claude on the web
2. If your apps meet all the other [conditions](#conditions-for-showing-an-app-on-the-artifacts-page) and none of them is listed, your organization may not have access
3. Keep your app working without an entry point, so people can still open it by asking Claude in a conversation

### Entry points that appear while you test but stay hidden for other people

An app that you see on the **Artifacts** page while you test can still be hidden for other people. For example, suppose you add your server by URL and the same server also has a Community listing:

* **You**: you keep the entry point on the connector that you added by URL
* **People who install the Community listing**: they have no entry point

To move from a Community listing to Verified, see [Connector verification](/docs/connectors/verification#list-your-own-connector).

## Next steps

* [Show your MCP App in the side panel or full screen](/docs/connectors/building/mcp-apps/display-modes): lay out the view for full screen and for the side panel
* [Test your connector](/docs/connectors/building/testing): add your server as a custom connector and open the app yourself
* [Submit a connector](/docs/connectors/building/submission): list your connector and its MCP App in the directory