# Open external links from MCP Apps
Source: https://claude.com/docs/connectors/building/mcp-apps/external-links

Declare allowed link destinations so ui/open-link requests from your directory connector's MCP App open without Claude's confirmation modal.

When your MCP App sends a `ui/open-link` request for a web URL, Claude shows an **Open external link** confirmation modal before navigating. The modal protects users from being silently redirected by an embedded app.

If your connector is published in the [Connectors Directory](/docs/connectors/directory), you can declare a set of trusted destinations that open immediately without the modal. Custom connectors and locally configured servers can't declare trusted destinations. To skip the modal for a directory connector, [allowlist your destinations](#allowlist-link-destinations) and send each request after a [real user gesture](#user-activation-requirement). Then [design your app](#design-for-the-modal) for the cases where the modal still appears.

## Default link behavior

A `ui/open-link` request for a web URL displays a confirmation modal showing the destination URL. If the user confirms, the link opens in a new tab. On the web and in Claude Desktop, the result has `isError: true` if the user dismisses the modal. On those platforms, Claude can also refuse a `ui/open-link` request without showing the modal while an approval request is waiting, and the result again has `isError: true`.
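
The following minimal sketch shows one way to branch on that result. The `SendOpenLink` transport and the `openExternalLink` helper are placeholders for illustration, so substitute whatever your app uses to send requests to the host.

```typescript
// The result can carry an `isError` flag, as described above.
interface OpenLinkResult {
  isError?: boolean;
}

// Hypothetical transport that sends a `ui/open-link` request for the given URL.
type SendOpenLink = (url: string) => Promise<OpenLinkResult>;

type LinkOutcome = "accepted" | "declined";

// Hypothetical helper that maps the raw result to an outcome for the UI.
async function openExternalLink(
  send: SendOpenLink,
  url: string,
): Promise<LinkOutcome> {
  const result = await send(url);
  // On the web and in Claude Desktop, a dismissed modal and a refused request both set `isError: true`.
  return result.isError === true ? "declined" : "accepted";
}
```

Because a dismissal and a refusal both set `isError: true` on the web and in Claude Desktop, the sketch reports them as one outcome. Leaving the link control enabled after `"declined"` lets the user try again.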

## Allowlist link destinations

A directory connector declares the destinations that skip the modal in its directory listing. Provide them in the **Allowed link URIs** field when you [submit](/docs/connectors/building/submission#allowed-link-uris) or update your listing.

Each entry must be an HTTPS origin or a custom URI scheme:

| Entry shape | Example | Matches |
| - | - | - |
| HTTPS origin | `https://docs.example.com` | Any `https://` URL whose hostname is exactly `docs.example.com`, case-insensitive. Subdomains don't match implicitly, so list each one you need. Port isn't compared. |
| Custom URI scheme | `example-app` or `example-app:` | Any URL with the scheme `example-app:`, typically a deep link into your native mobile or desktop app. Claude Desktop doesn't open these links. |

Entries that don't fit one of these shapes are ignored. This includes bare hostnames such as `example.com`, `http://` origins, and malformed values.
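
To catch ignored entries before you submit, you can approximate these shape rules locally. This is a sketch, not the directory's validator: `parseEntry` is a hypothetical helper.

```typescript
type AllowlistEntry =
  | { kind: "origin"; hostname: string }
  | { kind: "scheme"; scheme: string };

// Hypothetical pre-submission check. Returns null for entries likely to be ignored.
// It checks shape only, not whether a scheme name is reserved.
function parseEntry(raw: string): AllowlistEntry | null {
  // A bare hostname such as `example.com` isn't read as a scheme.
  const schemeMatch = /^([a-z][a-z0-9+.-]*)(:?)$/i.exec(raw);
  if (schemeMatch && (schemeMatch[2] === ":" || !raw.includes("."))) {
    return { kind: "scheme", scheme: schemeMatch[1].toLowerCase() };
  }

  let url: URL;
  try {
    url = new URL(raw);
  } catch {
    return null; // Bare hostnames and malformed values fail to parse.
  }

  // Only the scheme and hostname are matched.
  const isOrigin = url.protocol === "https:";

  // The URL parser lowercases the hostname of an https URL.
  return isOrigin ? { kind: "origin", hostname: url.hostname } : null;
}
```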

### Allowlist example

Given the following allowlist:

```text
https://example.com
https://docs.example.com
example-app
```

These destinations open immediately:

* `https://example.com/pricing`
* `https://docs.example.com/getting-started?ref=claude`
* `example-app://open/project/123`, except in Claude Desktop

These destinations still show the confirmation modal:

* `https://blog.example.com`, because the subdomain isn't listed
* `http://example.com`, because it isn't HTTPS
* `https://example.com.attacker.net`, because the hostname is different
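
The matching rules behind these results can be sketched as an exact lookup on the parsed URL. The `matchesAllowlist` function is a hypothetical approximation, not Claude's implementation, and it leaves out platform differences such as Claude Desktop not opening custom-scheme links.

```typescript
// The example allowlist, split by entry shape.
const allowedHosts = new Set(["example.com", "docs.example.com"]);
const allowedSchemes = new Set(["example-app"]);

// Hypothetical approximation of the documented matching rules.
function matchesAllowlist(destination: string): boolean {
  let url: URL;
  try {
    url = new URL(destination);
  } catch {
    return false; // Unparseable destinations never match.
  }

  if (url.protocol === "https:") {
    // `hostname` is lowercased and excludes the port, so the lookup is
    // case-insensitive and ignores the port.
    return allowedHosts.has(url.hostname);
  }

  // `protocol` ends with a colon, which the stored scheme names omit.
  return allowedSchemes.has(url.protocol.slice(0, -1));
}

console.log(matchesAllowlist("https://example.com/pricing")); // true
console.log(matchesAllowlist("https://example.com.attacker.net")); // false
```

Comparing the whole parsed hostname matters here. A string prefix check such as `startsWith("https://example.com")` would wrongly accept `https://example.com.attacker.net`.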

### Restrictions on custom schemes

A custom-scheme entry must name a scheme your application registers and owns. Entries that name a generic, browser-internal, or platform-reserved scheme are rejected. This includes `http`, `https`, `file`, `data`, `javascript`, `blob`, `mailto`, `tel`, `sms`, `intent`, `android-app`, browser-extension schemes, and Windows shell schemes such as `search-ms` and `shell`.
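
A small check against the schemes named above can flag entries that would be rejected. This sketch is incomplete by design: `findReservedSchemes` is a hypothetical helper, the two browser-extension scheme names are assumptions, and the directory may reject schemes that aren't listed here.

```typescript
const RESERVED_SCHEMES = new Set([
  "http", "https", "file", "data", "javascript", "blob",
  "mailto", "tel", "sms", "intent", "android-app",
  "search-ms", "shell",
  // Assumption: two examples of browser-extension schemes.
  "chrome-extension", "moz-extension",
]);

// Hypothetical helper. Returns the entries that name a known reserved scheme.
function findReservedSchemes(entries: string[]): string[] {
  return entries.filter((entry) => {
    // Normalize case and drop the optional trailing colon before the lookup.
    const scheme = entry.toLowerCase().replace(/:$/, "");
    return RESERVED_SCHEMES.has(scheme);
  });
}
```

An empty result only means that no entry matched this partial list. It doesn't confirm that your application registers and owns the scheme.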

## User-activation requirement

Claude bypasses the modal only when the `ui/open-link` request follows a real user gesture in your app, such as a button click.

If your app sends `ui/open-link` without a preceding gesture, for example programmatically, on a timer, or after the browser's activation window has expired, Claude doesn't bypass the modal. The user's confirmation click in the modal then supplies the gesture the browser requires to open a new tab.

> [!NOTE]
>
> A bypassed `ui/open-link` request resolves successfully once the open is attempted. It doesn't indicate whether the browser actually opened the tab, so don't treat the response as confirmation that the user reached the destination.
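
One way to stay inside the activation window is to resolve the URL ahead of time and send the request directly from the click handler. In this minimal sketch, `sendOpenLink`, `onError`, and `wireLinkButton` are hypothetical names, and `sendOpenLink` stands in for whatever issues `ui/open-link` in your app.

```typescript
// Hypothetical function that sends a `ui/open-link` request to the host.
type SendOpenLink = (url: string) => Promise<unknown>;

// Hypothetical helper. `button` is typically an HTMLButtonElement.
function wireLinkButton(
  button: EventTarget,
  url: string,
  sendOpenLink: SendOpenLink,
  onError: (error: unknown) => void,
): void {
  button.addEventListener("click", () => {
    // Nothing is awaited before this call, so the request leaves right
    // after the click instead of after a fetch or a timer.
    // A resolved promise doesn't prove the tab opened, so only
    // rejections are handled here.
    sendOpenLink(url).catch(onError);
  });
}
```

If the URL comes from a tool call or a network request, fetch it before you enable the button. Waiting for it inside the handler risks letting the activation window expire.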

## Design for the modal

Even with an allowlist configured, the modal still appears in some cases, so your app should remain usable when it does:

* Custom and local connectors can't declare an allowlist, and your app may run outside the directory during development or in self-hosted deployments
* Web destinations that aren't on your allowlist, or that you added after your last published directory update, show the modal
* Requests without user activation don't bypass the modal

Provide enough context in your UI, such as link text that names the destination, for the user to recognize the URL shown in the modal.
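
For example, a link label can include the destination host so that it lines up with the URL in the modal. The `linkLabel` helper and its label format below are assumptions for illustration.

```typescript
// Hypothetical helper. Throws a TypeError if `destination` isn't a valid URL.
function linkLabel(action: string, destination: string): string {
  const url = new URL(destination);
  const isWeb = url.protocol === "https:" || url.protocol === "http:";
  // Show the hostname for web URLs and the scheme for deep links.
  const target = isWeb ? url.hostname : url.protocol;
  return `${action} (${target})`;
}

console.log(linkLabel("View pricing", "https://example.com/pricing"));
// View pricing (example.com)
```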

## Next steps

* [Submit a connector](/docs/connectors/building/submission#allowed-link-uris): where the **Allowed link URIs** field fits in your directory submission
* [Design guidelines](/docs/connectors/building/mcp-apps/design-guidelines#interaction-patterns): which interactions belong in your app and which belong in chat
* [Troubleshoot MCP Apps](/docs/connectors/building/mcp-apps/troubleshooting): developer tools for inspecting your app's requests