# Get started with MCP Apps
Source: https://claude.com/docs/connectors/building/mcp-apps/getting-started

See what an MCP App can do in Claude, such as the side panel, app tools, and embedded websites, then try an example and build your own with the SDK.

An MCP App is interactive UI, such as a chart or map, that your MCP server provides and Claude renders inside a conversation. You build one with the [MCP Apps SDK](https://modelcontextprotocol.github.io/ext-apps/api/index.html) as part of your own MCP server.

This page is for developers who have an MCP server, or are building one, and want it to show UI in Claude.

> [!NOTE]
>
> These cases are covered on other pages:
>
> * **Deciding whether your MCP server needs UI**: see [Decide what to include in your plugin](/docs/connectors/building/what-to-build)
> * **Building the server first**: see [Build an MCP server for Claude](/docs/connectors/building/index)
> * **Finding and using connectors that have an MCP App**: see [Use interactive connectors in Claude](https://support.claude.com/en/articles/13454812-use-interactive-connectors-in-claude)

Start at the section that matches where you are:

* **Scoping an app, or extending one that already renders in Claude**: see [what an MCP App can do in Claude](#what-an-mcp-app-can-do-in-claude), such as opening in the side panel, embedding your website, or giving Claude tools to call
* **New to MCP Apps**: [try an example in Claude Desktop](#try-an-example-mcp-app-in-claude-desktop) to see how an MCP App looks and behaves
* **Ready to build**: [check what a capability requires](#check-what-a-capability-requires), then [build your own MCP App](#build-your-own-mcp-app) from a quickstart, an example implementation, or the MCP Apps skills for AI coding agents

## What an MCP App can do in Claude

* **[Side panel and full screen](/docs/connectors/building/mcp-apps/display-modes)**: show your app beside the conversation or full screen when it needs more room than the conversation gives it
* **[Entry points](/docs/connectors/building/mcp-apps/entry-points)**: let people open your app from the **Artifacts** page in Claude without asking Claude for it, and let them pin it to the sidebar
* **[App tools](/docs/connectors/building/mcp-apps/app-tools)**: register tools in your app's UI so that Claude can change what your app shows, such as a list on screen or the selected rows
* **[Messages](/docs/connectors/building/mcp-apps/send-messages)**: send Claude a message from your app, for example when someone clicks a button that asks Claude for a plan
* **[Embedded websites](/docs/connectors/building/mcp-apps/embedded-sites)**: load your own website in an `<iframe>` inside your app, such as your product's editor or dashboard
* **[Downloads](/docs/connectors/building/mcp-apps/download-files)**: save a file from your app to the user's device
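
To give a sense of how your app's UI uses these capabilities, here is a minimal sketch of two of them: messages and full screen. It assumes `app` is a connected SDK `App` whose `sendMessage()` and `requestDisplayMode()` methods take the argument shapes shown, so confirm them on each capability's page. The function name, the buttons, and the message text are hypothetical.

```javascript
// Hypothetical helper. Assumption: `app` is a connected MCP Apps SDK App, and
// sendMessage() and requestDisplayMode() accept these shapes and return promises.
function wireButtons(app, planButton, expandButton) {
  // Messages: send Claude a user message when someone clicks the button.
  planButton.addEventListener("click", () => {
    app
      .sendMessage({
        role: "user",
        content: [{ type: "text", text: "Make a plan from the selected rows." }],
      })
      .catch(console.error);
  });

  // Full screen: ask the host for more room.
  expandButton.addEventListener("click", () => {
    app.requestDisplayMode({ mode: "fullscreen" }).catch(console.error);
  });
}
```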

### Check what a capability requires

Some capabilities have requirements to check before you build, including these:

* **Organization access**: the side panel, entry points, app tools, and embedded websites in custom connectors aren't available in every organization. Before you build on one, follow the steps on that capability's page to check whether your organization has access. Test with the [unified Claude experience](https://support.claude.com/en/articles/16761823-claude-cowork-and-chat-are-one-claude), which combines chat and Cowork. Having that experience doesn't by itself mean that your organization has access.
* **Remote server**: app tools, entry points, and embedded websites need a connector that's backed by a [remote server](/docs/connectors/building/index#choose-where-the-server-runs)
* **Verified listing**: for a directory connector, entry points and embedded websites are available only under a [Verified](/docs/connectors/verification#verified) listing.
  * People who install your connector from a [Community](/docs/connectors/verification#community) listing don't get either one, even if both worked while you tested with a custom connector.
  * To compare a directory connector with a custom connector, see [Directory connectors vs custom connectors](/docs/connectors/building/directory-vs-custom).

Claude Desktop runs the [example servers](#try-an-example-mcp-app-in-claude-desktop) as local servers. App tools, entry points, and embedded websites need a remote server, so test them with your own server instead.

If your server runs on your machine, [expose it through a tunnel](/docs/connectors/building/testing#test-a-local-server) first. Then [add it to Claude as a custom connector](/docs/connectors/building/testing#test-in-claude-as-a-custom-connector). For the conditions on embedded websites in a custom connector, see [Where embedded sites load](/docs/connectors/building/mcp-apps/embedded-sites#where-embedded-sites-load).
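
The remote server and Verified listing rules combine differently for each capability. This minimal sketch restates them as a lookup. All names in it are hypothetical and aren't part of the SDK. It leaves out organization access, which you check on each capability's page, so an empty result doesn't guarantee that a capability is available.

```javascript
// Hypothetical lookup that restates two of the requirements on this page.
const REQUIREMENTS = {
  sidePanel: { remote: false, verified: false },
  appTools: { remote: true, verified: false },
  entryPoints: { remote: true, verified: true },
  embeddedWebsites: { remote: true, verified: true },
};

// `connector` is "custom", or the directory listing type: "verified" or "community".
function unmetRequirements(capability, { remoteServer, connector }) {
  const needs = REQUIREMENTS[capability];
  const unmet = [];
  if (needs.remote && !remoteServer) unmet.push("remote server");
  // The Verified rule applies to directory connectors, so "custom" passes it.
  if (needs.verified && connector === "community") unmet.push("Verified listing");
  return unmet;
}

console.log(unmetRequirements("entryPoints", { remoteServer: true, connector: "community" }));
```

With a remote server, `entryPoints` has no unmet requirements for a custom connector but needs a Verified listing once the same server is listed as Community.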

## Try an example MCP App in Claude Desktop

The MCP Apps repository publishes example servers that you run locally with `npx` and connect to Claude Desktop through its configuration file.

### Connect an example server

**1. Install Claude Desktop**

Install Claude Desktop and sign in.

**2. Open the configuration file**

Go to [**Settings > Developer**](https://claude.ai/desktop/settings/desktop/developer) and click **Edit Config**.

**3. Add an example server**

Add one of these example servers to your `claude_desktop_config.json`:

| Example | Description |
| - | - |
| [Customer Segmentation](https://github.com/modelcontextprotocol/ext-apps/tree/main/examples/customer-segmentation-server) | Data visualization with scatter charts and clustering analysis |
| [Map](https://github.com/modelcontextprotocol/ext-apps/tree/main/examples/map-server) | Interactive 3D globe viewer using CesiumJS |
| [ShaderToy](https://github.com/modelcontextprotocol/ext-apps/tree/main/examples/shadertoy-server) | Real-time GLSL shader compilation and display |
| [Sheet Music](https://github.com/modelcontextprotocol/ext-apps/tree/main/examples/sheet-music-server) | ABC notation rendering with interactive audio playback |

The MCP Apps repository has [more examples](https://github.com/modelcontextprotocol/ext-apps/tree/main/examples), each with a ready-to-use config snippet.

The following config entries, one for each example in the table, run the server with `npx`, which fetches the latest published version each time. If you keep an entry after trying it out, pin a version, such as `@modelcontextprotocol/server-map@2.0.1`.

```json Customer Segmentation theme={null}
{
  "mcpServers": {
    "customer-segmentation": {
      "command": "npx",
      "args": ["-y", "@modelcontextprotocol/server-customer-segmentation", "--stdio"]
    }
  }
}
```

```json Map theme={null}
{
  "mcpServers": {
    "map": {
      "command": "npx",
      "args": ["-y", "@modelcontextprotocol/server-map", "--stdio"]
    }
  }
}
```

```json ShaderToy theme={null}
{
  "mcpServers": {
    "shadertoy": {
      "command": "npx",
      "args": ["-y", "@modelcontextprotocol/server-shadertoy", "--stdio"]
    }
  }
}
```

```json Sheet Music theme={null}
{
  "mcpServers": {
    "sheet-music": {
      "command": "npx",
      "args": ["-y", "@modelcontextprotocol/server-sheet-music", "--stdio"]
    }
  }
}
```
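
Each snippet above is a complete file, so to run more than one example, put the entries under a single `mcpServers` key. This minimal sketch builds such a config with one pinned and one unpinned entry. The `withExampleServer` helper is hypothetical, and it only prints the JSON rather than writing to your configuration file.

```javascript
// Hypothetical helper: returns a copy of `config` with one more npx entry,
// keeping any servers and other top-level keys that are already there.
function withExampleServer(config, name, pkg, version) {
  // Appending "@<version>" pins the package; omit `version` to leave it unpinned.
  const spec = version ? `${pkg}@${version}` : pkg;
  return {
    ...config,
    mcpServers: {
      ...config.mcpServers,
      [name]: { command: "npx", args: ["-y", spec, "--stdio"] },
    },
  };
}

let config = {};
config = withExampleServer(config, "map", "@modelcontextprotocol/server-map", "2.0.1");
config = withExampleServer(config, "shadertoy", "@modelcontextprotocol/server-shadertoy");
console.log(JSON.stringify(config, null, 2));
```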

**4. Save and restart**

Save the file and restart the desktop app to connect the server.
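
A trailing comma or a missing brace makes the file invalid JSON. As an optional check before you restart, this minimal sketch parses the file and lists the command for each server. The script and its `describeServers` function are hypothetical, and it assumes every entry uses `command` and `args` like the snippets on this page.

```javascript
const fs = require("node:fs");

// Hypothetical helper. JSON.parse throws a SyntaxError if the text is invalid JSON.
function describeServers(text) {
  const { mcpServers = {} } = JSON.parse(text);
  return Object.entries(mcpServers).map(
    ([name, { command, args = [] }]) => `${name}: ${[command, ...args].join(" ")}`
  );
}

// Pass the path of claude_desktop_config.json as the first argument.
const configPath = process.argv[2];
if (configPath) {
  console.log(describeServers(fs.readFileSync(configPath, "utf8")).join("\n"));
}
```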

### Ask Claude to use the app

Once the server is connected, prompt Claude to use it. For example, with the customer segmentation server connected, ask Claude to show you recent customer data.

If Claude asks for permission to display the app, click **Allow once**, or **Always allow** for a server you trust. The MCP App renders inline in the conversation.

If the tool runs but no app appears, [Troubleshoot MCP Apps](/docs/connectors/building/mcp-apps/troubleshooting#tool-call-appears-but-the-app-is-invisible) lists what to check.

## Build your own MCP App

* [Add an interactive UI to your MCP server](/docs/connectors/building/mcp-apps/quickstart): add a one-tool MCP App to the quickstart server on this site, in plain JavaScript with no build step
* [MCP Apps Quickstart](https://modelcontextprotocol.github.io/ext-apps/api/documents/Quickstart.html): step-by-step guide to building your first MCP App
* [SDK API documentation](https://modelcontextprotocol.github.io/ext-apps/api/index.html): full API reference
* [Example implementations](https://github.com/modelcontextprotocol/ext-apps/tree/main/examples): vanilla JS, React, Vue, Svelte, and more

To test a server on your machine as a custom connector in Claude, see [Test a local server](/docs/connectors/building/testing#test-a-local-server).

### Register tools and resources once for every host

An MCP App can run in Claude and in other hosts that support MCP Apps from one codebase.

* **On the server**: register your tools and resources with [`registerAppTool()`](https://modelcontextprotocol.github.io/ext-apps/api/functions/server-helpers.registerAppTool.html) and [`registerAppResource()`](https://modelcontextprotocol.github.io/ext-apps/api/functions/server-helpers.registerAppResource.html), which generate each host's metadata for you
* **In the app**: call [`App.connect()`](https://modelcontextprotocol.github.io/ext-apps/api/classes/app.App.html#connect) without a transport argument, and the SDK detects the host and picks the transport
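
This minimal sketch shows both halves for a hypothetical one-tool clock app. The SDK exports are passed in as arguments so that the sketch stands alone; in a real project, the two functions live in separate server and app files that import them. The argument order of the register helpers, the `_meta.ui.resourceUri` field, the MIME type, and the `ontoolresult` handler are assumptions to confirm in the SDK API documentation.

```javascript
// Hypothetical resource URI. The MIME type is an assumption to check in the SDK docs.
const RESOURCE_URI = "ui://clock/app.html";
const MIME_TYPE = "text/html;profile=mcp-app";

// Server side. Assumption: (server, name, config, handler) for tools and
// (server, name, uri, config, handler) for resources.
function registerClock(server, { registerAppTool, registerAppResource }, html) {
  registerAppTool(
    server,
    "get-time",
    {
      description: "Returns the current server time.",
      inputSchema: {},
      // Links the tool to the UI resource registered below.
      _meta: { ui: { resourceUri: RESOURCE_URI } },
    },
    async () => ({ content: [{ type: "text", text: new Date().toISOString() }] })
  );

  registerAppResource(server, "Clock UI", RESOURCE_URI, { mimeType: MIME_TYPE }, async () => ({
    contents: [{ uri: RESOURCE_URI, mimeType: MIME_TYPE, text: html }],
  }));
}

// App side. `output` is the element that shows the tool result.
async function startClock(App, output) {
  const app = new App({ name: "Clock", version: "1.0.0" });
  // Set the handler before connecting so that it's in place for the first result.
  app.ontoolresult = (result) => {
    output.textContent = result.content?.find((item) => item.type === "text")?.text ?? "";
  };
  await app.connect(); // No transport argument: the SDK picks the transport.
  return app;
}
```

Neither function names a host, which is what lets the same code run in Claude and in other hosts.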

### Set `ui.domain` for Claude

Each host defines its own format for the [`Resource._meta.ui.domain`](https://modelcontextprotocol.github.io/ext-apps/api/interfaces/app.McpUiResourceMeta.html#domain) field, the sandbox origin your app is served from. Put the field on the content item that your `resources/read` handler returns, with the rest of the resource's `_meta.ui`.
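
A minimal sketch of that placement follows. The `buildReadResult` helper and the `ui://` URI are hypothetical, the MIME type is an assumption to confirm in the SDK API documentation, and the domain is the value this section gives for `https://example.com/mcp`.

```javascript
// Hypothetical helper that builds the result of a resources/read handler.
function buildReadResult(uri, html, domain) {
  return {
    contents: [
      {
        uri,
        mimeType: "text/html;profile=mcp-app", // Assumption: check the SDK docs.
        text: html,
        // _meta.ui goes on the content item, not on the top-level result.
        _meta: { ui: { domain } },
      },
    ],
  };
}

const readResult = buildReadResult(
  "ui://example/app.html", // Hypothetical URI.
  "<!doctype html><p>Hello</p>",
  "c3d80a4ed901ee05b21755a88273b4a4.claudemcpcontent.com"
);
console.log(JSON.stringify(readResult, null, 2));
```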

For Claude, the value is the first 32 hex characters of the SHA-256 of your server URL, followed by `.claudemcpcontent.com`. Compute it with this command, replacing `https://example.com/mcp` with your server URL:

```shell theme={null}
node -e 'const yourServerUrl = "https://example.com/mcp"; console.log(require("crypto").createHash("sha256").update(yourServerUrl).digest("hex").slice(0,32) + ".claudemcpcontent.com")'
```

For `https://example.com/mcp`, the command prints:

```text theme={null}
c3d80a4ed901ee05b21755a88273b4a4.claudemcpcontent.com
```
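
To avoid hardcoding the value, you can run the same computation when your server starts. This minimal sketch wraps it in a function. The function name and the `MCP_SERVER_URL` environment variable are hypothetical.

```javascript
const { createHash } = require("node:crypto");

// Hypothetical helper: first 32 hex characters of SHA-256(serverUrl), plus the suffix.
function claudeUiDomain(serverUrl) {
  const hex = createHash("sha256").update(serverUrl).digest("hex");
  return `${hex.slice(0, 32)}.claudemcpcontent.com`;
}

// MCP_SERVER_URL is a hypothetical variable that holds your server URL.
console.log(claudeUiDomain(process.env.MCP_SERVER_URL ?? "https://example.com/mcp"));
```

The hash covers the exact string you pass in, so `https://example.com/mcp` and `https://example.com/mcp/` produce different values.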

If Claude shows an error instead of your app after you set this value, see [Troubleshoot MCP Apps](/docs/connectors/building/mcp-apps/troubleshooting#ui-domain-validation-fails).

### Build with an AI coding agent

If you use an AI coding agent, the [MCP Apps skills](https://github.com/modelcontextprotocol/ext-apps/tree/main/plugins/mcp-apps) guide it through MCP App development. They work in any agent that supports the [Agent Skills](https://agentskills.io) standard, including Claude Code.

In Claude Code, install the MCP Apps skills plugin with these commands:

```text theme={null}
/plugin marketplace add modelcontextprotocol/ext-apps
/plugin install mcp-apps@mcp-apps
```

After the plugin is installed, ask your agent to "Create an MCP App" or "Add a UI to my MCP tool".

### Migrate from the OpenAI Apps SDK

If you have an existing app built on the OpenAI Apps SDK, follow the [migration reference](https://modelcontextprotocol.github.io/ext-apps/api/documents/Migrate_OpenAI_App.html) to move it to the MCP Apps SDK. The MCP Apps skills can also do the migration: ask your agent to "Migrate from OpenAI Apps SDK" or "Convert my OpenAI App to an MCP App".

If your tools already declare global [entry points](/docs/connectors/building/mcp-apps/entry-points) under the `openai/ui` key, see [Mark a tool as a global entry point](/docs/connectors/building/mcp-apps/entry-points#mark-a-tool-as-a-global-entry-point) for what else each tool needs in Claude.

After you migrate, [one codebase can run in Claude and in other hosts that support MCP Apps](#register-tools-and-resources-once-for-every-host). One value that still differs between hosts is [`ui.domain`](#set-ui-domain-for-claude), because each host has its own format.
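
One way to keep that difference out of the shared code is a per-host lookup. This minimal sketch assumes your server already knows which host it's serving, for example from its deployment settings, and that omitting `domain` is acceptable for a host you haven't configured. The names are hypothetical, and the Claude value is the one for `https://example.com/mcp`.

```javascript
// Hypothetical table: add one entry per host, in the format that host defines.
const UI_DOMAINS = {
  claude: "c3d80a4ed901ee05b21755a88273b4a4.claudemcpcontent.com",
};

// Returns the resource's _meta. Assumption: `host` comes from your own settings.
function resourceMeta(host, ui = {}) {
  const domain = UI_DOMAINS[host];
  // Leave `domain` out for an unconfigured host instead of sending Claude's value.
  return { ui: domain ? { ...ui, domain } : { ...ui } };
}

console.log(resourceMeta("claude"));
```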

## Send feedback on MCP Apps

To report a problem or suggest a change to MCP Apps, email [mcp-apps@anthropic.com](mailto:mcp-apps@anthropic.com) or open an issue on the [ext-apps repository](https://github.com/modelcontextprotocol/ext-apps/issues).

## Next steps

* [Design guidelines](/docs/connectors/building/mcp-apps/design-guidelines): display modes, mobile layout, and style variables for an app that feels native to Claude
* [Troubleshoot MCP Apps](/docs/connectors/building/mcp-apps/troubleshooting): developer tools and fixes for an app that doesn't render
* [Submit a connector](/docs/connectors/building/submission): list your server and its MCP App screenshots in the directory
* [Manage your listing after publishing](/docs/connectors/building/after-publishing#update-a-published-connector-or-plugin): update a connector that's already listed in the directory