# Supersede older widget instances
Source: https://claude.com/docs/connectors/building/mcp-apps/instance-supersession

Keep only the newest copy of an MCP App widget active when Claude calls its tool more than once in a conversation, using a server key and BroadcastChannel.

Each time Claude calls a tool that renders an MCP App, Claude mounts a separate iframe in the conversation. No host API unmounts earlier instances when a newer one appears, so by default several live copies of the same widget stay in the conversation. Each copy independently sends [messages](/docs/connectors/building/mcp-apps/send-messages) and [model-context updates](https://modelcontextprotocol.github.io/ext-apps/api/classes/app.App.html#updatemodelcontext) (data a widget makes available for Claude to read through a tool call rather than alongside the user's message).

This page is for MCP App developers whose widget represents a single piece of state, such as a shopping cart or a dashboard, where only the most recent instance should remain interactive. It shows how to use [`BroadcastChannel`](https://developer.mozilla.org/docs/Web/API/BroadcastChannel) so earlier instances disable themselves: [mint an election key on the server](#mint-the-election-key-on-the-server), [run the election in the widget](#run-the-election-in-the-widget), then [handle the production edge cases](#handle-production-edge-cases).

The snippets assume you have registered a UI resource and tool and created an `App` instance from `@modelcontextprotocol/ext-apps`. If you haven't, start with the [SDK Quickstart](https://modelcontextprotocol.github.io/ext-apps/api/documents/Quickstart.html).

## Understand how supersession works

Claude serves all widget iframes from a single connector from the same sandbox origin on `*.claudemcpcontent.com`, and the iframe sandbox includes [`allow-same-origin`](https://developer.mozilla.org/docs/Web/HTML/Element/iframe#sandbox). A `BroadcastChannel` opened in one instance therefore reaches every other instance from the same connector in the current conversation. A fixed `ui.domain` can widen that scope, as [Channel scope and `ui.domain`](#channel-scope-and-ui-domain) explains.

The supersession pattern uses that shared `BroadcastChannel` to elect the newest instance:

1. **The server stamps each tool result with an election key**: it returns a `{createdAt, seq}` pair in [`structuredContent`](https://modelcontextprotocol.io/specification/latest/server/tools#structured-content), the typed JSON payload slot of an MCP tool result. `createdAt` is server wall-clock time and `seq` is a monotonic counter. When Claude calls the tool, the result is stored in the conversation transcript.
2. **A widget announces its key on a shared channel**: shortly after `connect()` resolves, the host delivers the tool result that mounted this widget, through the SDK's [`toolresult` event](https://modelcontextprotocol.github.io/ext-apps/api/types/app.AppEventMap.html). The widget opens a `BroadcastChannel` and, if that event carries its key, broadcasts the key.
3. **A widget that sees a younger sibling marks itself superseded**: it greys out its UI, disables its buttons, and short-circuits all calls that mutate model context or inject messages.

The election covers only the copies that are currently loaded. Claude can unload a copy that's far out of view, so if the newest copy is unloaded when the user scrolls back to an older one, the older copy hears from no younger sibling and can become active again.
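
The election rule can be sketched as a pure function over the loaded copies. This is a minimal illustration, not SDK code: `LoadedCopy`, `isNewer`, `liveCopies`, and the sample keys are hypothetical names and values.

```ts theme={null}
// Hypothetical shape: one entry per copy of the widget that is currently loaded.
type LoadedCopy = { instanceId: string; createdAt: number; seq: number };

// True when `a` ranks newer than `b`: createdAt first, then seq, then instance ID.
function isNewer(a: LoadedCopy, b: LoadedCopy): boolean {
  if (a.createdAt !== b.createdAt) return a.createdAt > b.createdAt;
  if (a.seq !== b.seq) return a.seq > b.seq;
  return a.instanceId > b.instanceId;
}

// A copy stays live when no loaded sibling ranks newer than it.
function liveCopies(loaded: LoadedCopy[]): string[] {
  return loaded
    .filter((copy) => !loaded.some((other) => isNewer(other, copy)))
    .map((copy) => copy.instanceId);
}

// Made-up keys for two tool calls.
const olderCopy: LoadedCopy = { instanceId: "a", createdAt: 1000, seq: 1 };
const newerCopy: LoadedCopy = { instanceId: "b", createdAt: 2000, seq: 2 };

const bothLoaded = liveCopies([olderCopy, newerCopy]); // ["b"]
const newerUnloaded = liveCopies([olderCopy]); // ["a"]
```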

## Mint the election key on the server

Use [`registerAppTool`](https://modelcontextprotocol.github.io/ext-apps/api/functions/server-helpers.registerAppTool.html) to register the tool, and return the key in `structuredContent` alongside your normal tool output. A per-process counter works for a demo. A production server should derive the key from something durable, such as a database row ID or a version number on the underlying record. This example registers a `show_cart` tool that returns the key with the cart contents:

```ts theme={null}
import { registerAppTool } from "@modelcontextprotocol/ext-apps/server";
import { z } from "zod";

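// server: the MCP server instance you already created.
// Demo only: this counter resets whenever the process restarts.
let callSeq = 0;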

registerAppTool(
  server,
  "show_cart",
  {
    title: "Show cart",
    description: "Render the user's shopping cart as an interactive widget.",
    inputSchema: { items: z.array(z.string()).optional() },
    _meta: { ui: { resourceUri: "ui://cart-demo/cart.html" } },
  },
  async ({ items }) => {
    const list = items ?? [];
    const seq = ++callSeq;
    const createdAt = Date.now();
    return {
      content: [{ type: "text", text: `Cart rendered with ${list.length} item(s).` }],
      // The election key travels with the tool result.
      structuredContent: { items: list, seq, createdAt },
    };
  },
);
```
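
One way to make the key durable is sketched here, assuming each `show_cart` call inserts a row whose auto-increment ID and timestamp are both assigned by the database. `CartRenderRow`, `keyFromRow`, and `cartToolResult` are hypothetical names, and the insert itself is left to your data layer.

```ts theme={null}
// Hypothetical row returned by your insert; the database assigns both fields.
type CartRenderRow = { id: number; insertedAt: Date };

// Map the row onto the {createdAt, seq} election key.
function keyFromRow(row: CartRenderRow): { createdAt: number; seq: number } {
  return { createdAt: row.insertedAt.getTime(), seq: row.id };
}

// Build the same result shape the show_cart handler returns.
function cartToolResult(items: string[], row: CartRenderRow) {
  return {
    content: [{ type: "text" as const, text: `Cart rendered with ${items.length} item(s).` }],
    structuredContent: { items, ...keyFromRow(row) },
  };
}

// Made-up row for illustration.
const cartResult = cartToolResult(["apple"], { id: 42, insertedAt: new Date(5000) });
// cartResult.structuredContent: { items: ["apple"], createdAt: 5000, seq: 42 }
```

Because both fields come from one database, several server processes share a single clock and a single counter, and a restart doesn't reset `seq`.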

### Understand why the key comes from the server

Client mount time doesn't reflect tool-call order. When a user reopens a stored conversation, Claude lazy-mounts widget cells as they scroll into view, so an older widget can mount after a newer one and would rank as newest in an election based on client timestamps. The server-minted key is written into the transcript when Claude calls the tool, so it preserves tool-call order no matter when a widget mounts.
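
A small worked case shows the difference, assuming the user reopens a conversation at the bottom and then scrolls up to the older widget. The `WidgetCell` type, the `newestBy` helper, and the timestamps are hypothetical.

```ts theme={null}
// Hypothetical record of one widget cell in a reopened conversation.
type WidgetCell = { toolCall: string; serverCreatedAt: number; mountedAt: number };

// Return the tool call whose chosen timestamp is largest.
function newestBy(cells: WidgetCell[], pick: (cell: WidgetCell) => number): string {
  return cells.reduce((best, cell) => (pick(cell) > pick(best) ? cell : best)).toolCall;
}

// Made-up values: the older call mounts last because the user scrolled up to it.
const cells: WidgetCell[] = [
  { toolCall: "older", serverCreatedAt: 1000, mountedAt: 9500 },
  { toolCall: "newer", serverCreatedAt: 2000, mountedAt: 9000 },
];

const winnerByMountTime = newestBy(cells, (cell) => cell.mountedAt); // "older"
const winnerByServerKey = newestBy(cells, (cell) => cell.serverCreatedAt); // "newer"
```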

## Run the election in the widget

The snippets in this section form a single module. Paste them in order into your widget entry file.

### Read the key from the `toolresult` event

Connect and read the values you need from the host: your instance ID from [`hostContext.toolInfo`](https://modelcontextprotocol.github.io/ext-apps/api/interfaces/app.McpUiHostContext.html#toolinfo), and the server-minted key from the `toolresult` event. The event's `structuredContent` is typed `Record<string, unknown>`, so cast it to the shape your server returns:

```ts theme={null}
import { App } from "@modelcontextprotocol/ext-apps";

type CartResult = { items?: string[]; createdAt?: number; seq?: number };

const app = new App({ name: "cart-demo", version: "1.0.0" });

let superseded = false;
let keyFinalized = false;
let orderKey: number | undefined;
let seq: number | undefined;
let items: string[] = [];

app.addEventListener("toolresult", (params) => {
  const sc = params.structuredContent as CartResult | undefined;
  if (sc?.items) items = sc.items;
  if (sc && Number.isFinite(sc.createdAt)) {
    orderKey = sc.createdAt;
    seq = Number.isFinite(sc.seq) ? sc.seq : undefined;
    keyFinalized = true;
    announce(); // defined in "Broadcast and compare on a shared channel" below
  }
});

await app.connect();
const hostContext = app.getHostContext();
const instanceId = hostContext?.toolInfo?.id ?? crypto.randomUUID();
```

If the event carries no key, this listener never sets `keyFinalized` or calls `announce()`. The widget then sits out the election and stays live even when a newer copy appears.
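
A cast gives no runtime guarantee about the payload. If you prefer to check it explicitly, a small parser like this sketch makes the missing-key case visible in the return type. `readElectionKey` and `ElectionKey` are hypothetical names, not part of the SDK.

```ts theme={null}
type ElectionKey = { orderKey: number; seq?: number };

// Hypothetical helper: returns undefined when createdAt is missing or not a finite number.
function readElectionKey(sc: Record<string, unknown> | undefined): ElectionKey | undefined {
  const createdAt = sc?.createdAt;
  if (typeof createdAt !== "number" || !Number.isFinite(createdAt)) return undefined;
  const seq = sc?.seq;
  // seq is only a tie-breaker, so an invalid value is dropped rather than rejected.
  return {
    orderKey: createdAt,
    seq: typeof seq === "number" && Number.isFinite(seq) ? seq : undefined,
  };
}

const withKey = readElectionKey({ items: [], createdAt: 1000, seq: 3 }); // { orderKey: 1000, seq: 3 }
const withoutKey = readElectionKey({ items: [] }); // undefined
```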

### Broadcast and compare on a shared channel

Broadcast the key and compare it against every sibling you hear from. The larger `createdAt` wins, with ties broken by `seq` and then by instance ID for determinism. Ignore inbound messages until your own key is finalized so you never reply with an undefined key:

```ts theme={null}
const channel = new BroadcastChannel("my-app-cart-supersede");
const peers = new Map<string, { orderKey: number; seq?: number; instanceId: string }>();

function isYounger(other: { orderKey: number; seq?: number; instanceId: string }) {
  // keyFinalized guards every call site, so orderKey is set by the time this runs.
  if (other.orderKey !== orderKey) return other.orderKey > orderKey!;
  if (other.seq != null && seq != null && other.seq !== seq) return other.seq > seq;
  return String(other.instanceId) > String(instanceId);
}

function recompute() {
  superseded = [...peers.values()].some(isYounger);
  render(); // defined in "Reflect the state in the UI" below
}

channel.onmessage = (ev) => {
  const msg = ev.data;
  if (!msg || msg.instanceId === instanceId) return;
  if (!keyFinalized) return;
  if (msg.type === "hello") {
    channel.postMessage({ type: "born", instanceId, orderKey, seq });
  }
  peers.set(msg.instanceId, msg);
  recompute();
};

function announce() {
  channel.postMessage({ type: "hello", instanceId, orderKey, seq });
  channel.postMessage({ type: "born", instanceId, orderKey, seq });
}
```
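
The `born` reply matters when an older widget mounts late, because it missed the newer widget's original announcement. This standalone simulation (not part of the widget module) traces that case with an in-memory queue standing in for `BroadcastChannel`. `SimWidget`, `post`, `drain`, and `mount` are hypothetical, and the comparison is reduced to `orderKey` alone.

```ts theme={null}
type SimMessage = { type: "hello" | "born"; instanceId: string; orderKey: number };
type SimWidget = { instanceId: string; orderKey: number; peers: Map<string, number> };

// Stand-ins for the set of mounted iframes and the channel's pending messages.
const mounted: SimWidget[] = [];
const pending: SimMessage[] = [];

function post(from: SimWidget, type: SimMessage["type"]): void {
  pending.push({ type, instanceId: from.instanceId, orderKey: from.orderKey });
}

// Deliver each message to every widget except its sender, replying to hello with born.
function drain(): void {
  while (pending.length > 0) {
    const msg = pending.shift()!;
    for (const widget of mounted) {
      if (widget.instanceId === msg.instanceId) continue;
      if (msg.type === "hello") post(widget, "born");
      widget.peers.set(msg.instanceId, msg.orderKey);
    }
  }
}

// Mount a widget and announce it, as announce() does.
function mount(instanceId: string, orderKey: number): SimWidget {
  const widget: SimWidget = { instanceId, orderKey, peers: new Map() };
  mounted.push(widget);
  post(widget, "hello");
  post(widget, "born");
  drain();
  return widget;
}

function isSuperseded(widget: SimWidget): boolean {
  return Array.from(widget.peers.values()).some((key) => key > widget.orderKey);
}

const newerWidget = mount("newer", 2000);
const olderWidget = mount("older", 1000); // mounts late

const newerSuperseded = isSuperseded(newerWidget); // false
const olderSuperseded = isSuperseded(olderWidget); // true, learned from the born reply
```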

### Gate host-mutating calls on `!superseded`

The election only matters if superseded instances actually stop talking to Claude. Guard every call to [`updateModelContext`](https://modelcontextprotocol.github.io/ext-apps/api/classes/app.App.html#updatemodelcontext) or [`sendMessage`](https://modelcontextprotocol.github.io/ext-apps/api/classes/app.App.html#sendmessage):

```ts theme={null}
// addButton, card, badge: elements in your widget's DOM.
// pickRandomItem: your own helper that returns a string.

function updateModelContext() {
  if (superseded) return;
  app.updateModelContext({
    content: [{ type: "text", text: `Cart has ${items.length} item(s): ${items.join(", ")}.` }],
  });
}

addButton.onclick = () => {
  if (superseded) return;
  items.push(pickRandomItem());
  render();
  updateModelContext();
};
```
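
With many call sites, a repeated `if (superseded) return` is easy to miss. One possible alternative is a wrapper that applies the check in a single place, shown here as a standalone sketch rather than part of the widget module. `whenLive` and `sendToHost` are hypothetical names, and the `sent` array stands in for a real call to `app.sendMessage` or `app.updateModelContext`.

```ts theme={null}
// Hypothetical helper: runs `action` only while the instance is live.
function whenLive<Args extends unknown[], Result>(
  isSuperseded: () => boolean,
  action: (...args: Args) => Result,
): (...args: Args) => Result | undefined {
  // The flag is read on every call, so a later supersession takes effect immediately.
  return (...args) => (isSuperseded() ? undefined : action(...args));
}

let supersededFlag = false;
const sent: string[] = []; // stands in for the host

const sendToHost = whenLive(
  () => supersededFlag,
  (text: string) => {
    sent.push(text);
  },
);

sendToHost("first"); // delivered
supersededFlag = true;
sendToHost("second"); // dropped
// sent: ["first"]
```

The wrapper takes a function rather than a boolean because a boolean argument would capture the value at wrap time.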

### Reflect the state in the UI

In your render function, disable buttons and show a banner that points the user to the newest instance:

```ts theme={null}
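// banner: an element in your widget's DOM whose text points to the newest instance.
function render() {
  card.classList.toggle("superseded", superseded);
  badge.textContent = superseded ? "Superseded" : "Live";
  banner.hidden = !superseded;
  addButton.disabled = superseded;
}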
```

## Handle production edge cases

The election in [Run the election in the widget](#run-the-election-in-the-widget) covers the common case. A production widget also accounts for channel scope under a fixed `ui.domain`, a server key that arrives late, mixed server and client timestamps, key caching across remounts, and the requests a custom `postMessage` bridge would drop.

### Channel scope and `ui.domain`

`BroadcastChannel` is same-origin only, and whether you set [`_meta.ui.domain`](https://modelcontextprotocol.github.io/ext-apps/api/interfaces/app.McpUiResourceMeta.html#domain) on your resource decides how far that origin extends:

* **Without `ui.domain`, the default**: Claude derives the iframe origin from the conversation and connector, so the broadcast is scoped to a single conversation.
* **With a fixed `ui.domain`**: the origin can be shared across conversations and tabs for your connector. Where it is, a fixed channel name lets a widget in one conversation supersede a widget in another.

Neither `hostContext` nor the tool-call arguments include a Claude-provided conversation ID. If you need both a fixed domain and per-conversation elections, generate your own scope key on the server, such as a UUID minted once per client connection, and return it in `structuredContent` for the widget to append to the channel name.
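
A minimal sketch of both halves follows, assuming your server framework exposes some identifier per client connection. `createScopeKeys`, `channelNameFor`, `connectionId`, and the `scopeKey` field are hypothetical names. The demo injects a counter where a real server would pass a UUID generator.

```ts theme={null}
// Server side (hypothetical): mint one scope key per connection and reuse it.
function createScopeKeys(mint: () => string): (connectionId: string) => string {
  const byConnection = new Map<string, string>();
  return (connectionId) => {
    let scopeKey = byConnection.get(connectionId);
    if (scopeKey === undefined) {
      scopeKey = mint();
      byConnection.set(connectionId, scopeKey);
    }
    return scopeKey;
  };
}

// Widget side (hypothetical): append the scope key from structuredContent.
function channelNameFor(base: string, scopeKey?: string): string {
  return scopeKey ? `${base}:${scopeKey}` : base;
}

let minted = 0;
const scopeKeyFor = createScopeKeys(() => `scope-${++minted}`);

const nameA1 = channelNameFor("my-app-cart-supersede", scopeKeyFor("conn-a")); // "my-app-cart-supersede:scope-1"
const nameA2 = channelNameFor("my-app-cart-supersede", scopeKeyFor("conn-a")); // same as nameA1
const nameB = channelNameFor("my-app-cart-supersede", scopeKeyFor("conn-b")); // "my-app-cart-supersede:scope-2"
```

Because the scope key arrives in `structuredContent`, the widget has to open its `BroadcastChannel` inside the `toolresult` listener instead of at module load. The key separates conversations only as far as the thing you mint it for maps to one conversation.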

### Fall back if the server key is delayed

The widget's `toolresult` listener in [Run the election in the widget](#run-the-election-in-the-widget) waits for the event before announcing. If you want the widget to participate in the election even when that event is slow to arrive, replace that listener with one that resolves a promise, and race the promise against a short timeout after `connect()`:

```ts theme={null}
let resolveServerKey!: (k: { orderKey: number; seq?: number }) => void;
const serverKeyReady = new Promise<{ orderKey: number; seq?: number }>(
  (r) => (resolveServerKey = r),
);

// Replaces the toolresult listener from the first widget snippet.
app.addEventListener("toolresult", (params) => {
  const sc = params.structuredContent as CartResult | undefined;
  if (sc?.items) items = sc.items;
  if (sc && Number.isFinite(sc.createdAt)) {
    resolveServerKey({ orderKey: sc.createdAt!, seq: sc.seq });
  }
});

// Place after the announce() definition in the broadcast snippet,
// so channel is initialized before announce() runs.
const serverKey = await Promise.race([
  serverKeyReady,
  new Promise<null>((r) => setTimeout(() => r(null), 1000)),
]);
orderKey = serverKey?.orderKey ?? Date.now();
seq = serverKey?.seq;
keyFinalized = true;
announce();
```

If the server key arrives after the timeout, adopt it, recompute `superseded` against the peers you have already heard from, and re-announce so siblings replace the fallback key they stored for this instance. The recomputed result may flip the instance back to live.
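
Those three steps could look like this standalone sketch. `ElectionState` and `adoptServerKey` are hypothetical names, and the sample values assume a client clock that runs behind the server, so the fallback key loses to a sibling.

```ts theme={null}
type OrderKey = { orderKey: number; seq?: number };
type Peer = OrderKey & { instanceId: string };

// Hypothetical bundle of the widget's module-level election variables.
type ElectionState = { instanceId: string; key: OrderKey; peers: Peer[]; superseded: boolean };

// Same ordering as isYounger: orderKey, then seq, then instance ID.
function outranks(peer: Peer, state: ElectionState): boolean {
  const own = state.key;
  if (peer.orderKey !== own.orderKey) return peer.orderKey > own.orderKey;
  if (peer.seq != null && own.seq != null && peer.seq !== own.seq) return peer.seq > own.seq;
  return peer.instanceId > state.instanceId;
}

function adoptServerKey(
  state: ElectionState,
  serverKey: OrderKey,
  announceKey: (key: OrderKey) => void,
): void {
  state.key = serverKey; // 1. adopt
  state.superseded = state.peers.some((peer) => outranks(peer, state)); // 2. recompute
  announceKey(serverKey); // 3. re-announce
}

// Made-up values: the fallback key 1500 lost to a sibling at 2000.
const lateState: ElectionState = {
  instanceId: "b",
  key: { orderKey: 1500 },
  peers: [{ instanceId: "a", orderKey: 2000, seq: 1 }],
  superseded: true,
};
const announced: OrderKey[] = [];

adoptServerKey(lateState, { orderKey: 2500, seq: 2 }, (key) => announced.push(key));
// lateState.superseded: false
```

In the widget module, run this logic from `serverKeyReady.then(...)` when the race returned `null`, and call `render()` afterward.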

### Don't compare server and client timestamps

If your widget falls back to a client-side `Date.now()` while waiting for the server key, tag the key with its source and refuse to compare a client value against a server value. A server `createdAt` from a tool call made hours ago is always smaller than a fresh client timestamp, so a mixed comparison would wrongly mark whichever instance happened to fall back as the live one. Include `keySource` in the broadcast payload, in both `announce()` and the `born` reply, and in the `peers` Map value type so siblings can read it:

```ts theme={null}
type KeySource = "server" | "client";
// Set this to "server" wherever you adopt the server-minted key, before announcing.
let keySource: KeySource = "client";

function isYounger(other: { orderKey: number; seq?: number; instanceId: string; keySource: KeySource }) {
  if ((other.keySource === "server") !== (keySource === "server")) return false;
  // keyFinalized guards every call site, so orderKey is set by the time this runs.
  if (other.orderKey !== orderKey) return other.orderKey > orderKey!;
  if (other.seq != null && seq != null && other.seq !== seq) return other.seq > seq;
  return String(other.instanceId) > String(instanceId);
}
```
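
One way to keep `keySource` in every payload is to build all messages in a single function. This standalone sketch also shows what the guard changes. `TaggedKey`, `buildAnnouncement`, `youngerThan`, and the timestamps are hypothetical, and `seq` is omitted for brevity.

```ts theme={null}
type TaggedKey = { instanceId: string; orderKey: number; keySource: "server" | "client" };

// Hypothetical builder for both announce() and the born reply.
function buildAnnouncement(type: "hello" | "born", own: TaggedKey) {
  return { type, ...own };
}

// True when `other` outranks `own`; keys from different sources never outrank each other.
function youngerThan(other: TaggedKey, own: TaggedKey): boolean {
  if (other.keySource !== own.keySource) return false;
  if (other.orderKey !== own.orderKey) return other.orderKey > own.orderKey;
  return other.instanceId > own.instanceId;
}

// Made-up values: the newest tool call ran earlier, and an older widget fell back just now.
const newestCall: TaggedKey = { instanceId: "new", orderKey: 2000, keySource: "server" };
const fellBack: TaggedKey = { instanceId: "old", orderKey: 900000, keySource: "client" };

const unguarded = fellBack.orderKey > newestCall.orderKey; // true, the wrong winner
const guarded = youngerThan(buildAnnouncement("hello", fellBack), newestCall); // false
```

While the sources differ, neither instance supersedes the other, so both stay live until the fallback instance adopts its server key.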

### Cache the key across remounts

On claude.ai on the web, [`hostContext.toolInfo.id`](https://modelcontextprotocol.github.io/ext-apps/api/interfaces/app.McpUiHostContext.html#toolinfo) can stay the same when a widget loads again, so you can persist the resolved server key to `localStorage` keyed by that ID and reuse it on the next mount until the `toolresult` event arrives. If that event carries a key, use it from then on.

Treat the `localStorage` cache as an optimization rather than a correctness guarantee. On Claude iOS, `toolInfo.id` is `undefined` when a stored conversation is rehydrated, so there is no stable per-instance cache key. Detect that case and skip the cache.
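
A minimal sketch of such a cache follows. `loadKey`, `saveKey`, `KeyStore`, and the storage key prefix are hypothetical names. The store is a parameter, so the widget can pass `localStorage` while the demo passes an in-memory map.

```ts theme={null}
type CachedKey = { orderKey: number; seq?: number };
type ToolId = string | number | undefined;

// The subset of the Web Storage interface this sketch needs.
type KeyStore = {
  getItem(key: string): string | null;
  setItem(key: string, value: string): void;
};

// Hypothetical prefix for this widget's entries.
const storageKeyFor = (toolId: string | number) => `my-app-cart-key:${toolId}`;

function saveKey(store: KeyStore, toolId: ToolId, key: CachedKey): void {
  if (toolId === undefined) return; // no stable ID, skip the cache
  try {
    store.setItem(storageKeyFor(toolId), JSON.stringify(key));
  } catch {
    // A failed write only loses the optimization.
  }
}

function loadKey(store: KeyStore, toolId: ToolId): CachedKey | undefined {
  if (toolId === undefined) return undefined;
  try {
    const raw = store.getItem(storageKeyFor(toolId));
    if (raw === null) return undefined;
    const parsed = JSON.parse(raw);
    // Treat anything without a numeric orderKey as a cache miss.
    return Number.isFinite(parsed?.orderKey) ? (parsed as CachedKey) : undefined;
  } catch {
    return undefined;
  }
}

// In-memory stand-in for localStorage.
const entries = new Map<string, string>();
const memoryStore: KeyStore = {
  getItem: (key) => entries.get(key) ?? null,
  setItem: (key, value) => {
    entries.set(key, value);
  },
};

saveKey(memoryStore, "call-1", { orderKey: 1000, seq: 1 });
const cacheHit = loadKey(memoryStore, "call-1"); // { orderKey: 1000, seq: 1 }
const cacheSkipped = loadKey(memoryStore, undefined); // undefined
```

Pass `hostContext?.toolInfo?.id` as the ID, not `instanceId`. The latter falls back to a random UUID, which would write entries that no later mount can read.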

### If you bypass the SDK `App` class

The snippets on this page use the SDK's [`App`](https://modelcontextprotocol.github.io/ext-apps/api/classes/app.App.html) class, which handles the full host request surface and is recommended for production. A minimal `postMessage` bridge you write yourself silently drops requests the host sends to the widget, such as `ping` (a liveness check) and [`ui/resource-teardown`](https://apps.extensions.modelcontextprotocol.io/api/interfaces/app.McpUiResourceTeardownRequest.html) (the host's request that the widget clean up before unmount).

claude.ai on the web doesn't send either request to widgets, and Claude iOS sends `ui/resource-teardown` only when the user navigates away from the conversation, so a bridge that ignores them loses nothing on those hosts.
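
If you still want a custom bridge to answer those requests, a minimal sketch could look like this. It assumes the host sends them as JSON-RPC 2.0 requests and accepts an empty result for both, so check the request reference before relying on it. `replyToHostRequest` and `cleanup` are hypothetical names.

```ts theme={null}
type RpcRequest = { jsonrpc: "2.0"; id: string | number; method: string; params?: unknown };
type RpcReply = {
  jsonrpc: "2.0";
  id: string | number;
  result?: object;
  error?: { code: number; message: string };
};

// Hypothetical handler: returns the reply your bridge posts back to the host.
function replyToHostRequest(req: RpcRequest, cleanup: () => void): RpcReply {
  switch (req.method) {
    case "ping":
      return { jsonrpc: "2.0", id: req.id, result: {} };
    case "ui/resource-teardown":
      cleanup(); // for example, close the BroadcastChannel
      // Assumption: an empty result acknowledges the teardown.
      return { jsonrpc: "2.0", id: req.id, result: {} };
    default:
      // -32601 is the JSON-RPC 2.0 code for "Method not found".
      return { jsonrpc: "2.0", id: req.id, error: { code: -32601, message: "Method not found" } };
  }
}

const cleanups: string[] = [];
const teardownReply = replyToHostRequest(
  { jsonrpc: "2.0", id: 7, method: "ui/resource-teardown" },
  () => cleanups.push("channel closed"),
);
// teardownReply: { jsonrpc: "2.0", id: 7, result: {} }
```

Replying with an error for unknown methods lets the host fail fast instead of waiting on a request the bridge dropped.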

## Next steps

* [Set `ui.domain` for Claude](/docs/connectors/building/mcp-apps/getting-started#set-ui-domain-for-claude): how to compute `_meta.ui.domain` for Claude
* [Troubleshoot MCP Apps](/docs/connectors/building/mcp-apps/troubleshooting): developer tools and fixes when a widget doesn't render
* [SDK API reference](https://modelcontextprotocol.github.io/ext-apps/api/index.html): `registerAppTool`, `App`, and `McpUiResourceMeta`