# Add an interactive UI to your MCP server
Source: https://claude.com/docs/connectors/building/mcp-apps/quickstart

Add an MCP App to the quickstart MCP server: register a ui:// resource with the MCP Apps SDK, link it to a tool, and check that the server advertises the UI.

An [MCP App](/docs/connectors/building/mcp-apps/getting-started) is interactive UI, such as a chart or map, that your MCP server provides and Claude renders inside a conversation. In this quickstart you give the `roll_dice` tool from [Build your first MCP server for Claude](/docs/connectors/building/quickstart) a small UI that draws each die and has a **Roll again** button. It takes about 50 more lines in the same `server.mjs` and no build tooling. By the end, your server advertises the UI the way an MCP Apps host expects, and you've checked that from the command line.

This quickstart is for developers who finished the first quickstart and have its server on their machine. It stops at what you can verify locally. To see the UI render, you need the server hosted where Claude can reach it, which [See the UI render in Claude](#see-the-ui-render-in-claude) covers.

> [!NOTE]
>
> * If you haven't built the quickstart server yet, start with [Build your first MCP server for Claude](/docs/connectors/building/quickstart)
> * If you want to see finished MCP Apps running in Claude first, see [Try an example MCP App in Claude Desktop](/docs/connectors/building/mcp-apps/getting-started#try-an-example-mcp-app-in-claude-desktop)
> * If you're adding UI to your own production server, see [Build your own MCP App](/docs/connectors/building/mcp-apps/getting-started#build-your-own-mcp-app) for the SDK documentation and full examples

## Install the MCP Apps SDK

The [MCP Apps SDK](https://github.com/modelcontextprotocol/ext-apps) has two halves: server helpers that attach UI metadata to your tools and resources, and a small browser client that the UI itself loads to talk to the host. One package provides both.

In your terminal, from the `mcp-quickstart` folder, install the `1.x` line of the package, which is the one that pairs with the `1.x` MCP SDK you already have:

```bash theme={null}
npm install @modelcontextprotocol/ext-apps@^1
```

Run `npm ls --depth=0` to confirm. The list now has three packages, though your exact version numbers may differ:

```text theme={null}
mcp-quickstart@1.0.0 /path/to/mcp-quickstart
+-- @modelcontextprotocol/ext-apps@1.7.5
+-- @modelcontextprotocol/sdk@1.30.1
`-- zod@4.6.5
```

This page was verified with `@modelcontextprotocol/ext-apps@1.7.5`.
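If you want to confirm the `1.x` pairing in a script rather than by eye, this is a minimal sketch. It assumes you pass in the text that `npm ls --depth=0 --json` prints, and `bothOnMajorOne` is a hypothetical helper name, not part of either package:

```js
// Hypothetical helper: true when both MCP packages are installed on a 1.x version.
function bothOnMajorOne(npmLsJson) {
  const { dependencies = {} } = JSON.parse(npmLsJson);
  const names = ['@modelcontextprotocol/ext-apps', '@modelcontextprotocol/sdk'];
  return names.every((name) => dependencies[name]?.version?.startsWith('1.') ?? false);
}

// Sample input, trimmed to the fields the helper reads.
const npmLsSample = JSON.stringify({
  dependencies: {
    '@modelcontextprotocol/ext-apps': { version: '1.7.5' },
    '@modelcontextprotocol/sdk': { version: '1.30.1' },
  },
});
console.log(bothOnMajorOne(npmLsSample)); // true
```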

## Add the UI to the tool

On the server, an MCP App is a resource with a `ui://` URI whose content is the HTML to render, plus a `_meta.ui.resourceUri` field on the tool that points at that resource. When a host that supports MCP Apps calls the tool, it reads that field, fetches the resource, and renders the HTML in a sandboxed frame.
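The link between the two is a URI lookup. This sketch models it with plain objects, so it isn't any host's actual code and doesn't go in `server.mjs`. The `resolveUi` helper, the `plain_tool` name, and the placeholder HTML are made up for illustration, and a `Map` stands in for the `resources/read` request a real host sends:

```js
// A tool entry that points at a UI resource.
const tool = { name: 'roll_dice', _meta: { ui: { resourceUri: 'ui://quickstart/dice' } } };

// Stand-in for the server's resources, keyed by URI (placeholder HTML).
const resources = new Map([['ui://quickstart/dice', { text: '<p>dice</p>' }]]);

// Hypothetical helper: return the HTML to render for a tool, or null if it has no UI.
function resolveUi(toolEntry, resourceMap) {
  const uri = toolEntry._meta?.ui?.resourceUri;
  if (!uri?.startsWith('ui://')) return null;
  return resourceMap.get(uri)?.text ?? null;
}

console.log(resolveUi(tool, resources)); // <p>dice</p>
console.log(resolveUi({ name: 'plain_tool' }, resources)); // null
```

Because the lookup is by exact URI, the tool and the resource should share one constant rather than two copies of the string.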

Make these edits to `server.mjs` in order. If you'd rather paste the whole file, it's in [The complete file](#the-complete-file) at the end of this section.

**1. Import the server helpers**

Add one import under the existing SDK imports at the top of `server.mjs`. `registerAppTool` and `registerAppResource` wrap the SDK's own `registerTool` and `registerResource` and fill in the UI metadata for you:

```js server.mjs {4} theme={null}
import { McpServer } from '@modelcontextprotocol/sdk/server/mcp.js';
import { StreamableHTTPServerTransport } from '@modelcontextprotocol/sdk/server/streamableHttp.js';
import { createMcpExpressApp } from '@modelcontextprotocol/sdk/server/express.js';
import { registerAppTool, registerAppResource, RESOURCE_MIME_TYPE } from '@modelcontextprotocol/ext-apps/server';
import { z } from 'zod';
```

**2. Write the UI as an HTML string**

Below the imports and above `function buildServer()`, add the resource URI and the HTML the host will render. The HTML is ordinary markup plus one `<script type="module">`. It lives inside a template literal, so the script avoids backticks and `${` and joins strings with `+` instead. The highlighted lines are the ones that make it an MCP App: the script loads the SDK's browser client, `App`, from a CDN copy of the version you installed, registers handlers for the tool's input and result, wires the button to call the tool again through the host, and then connects:

```js server.mjs {1,16,18,26-29} theme={null}
const DICE_UI = 'ui://quickstart/dice'; // MCP App resources use the ui:// scheme

const DICE_HTML = `<!DOCTYPE html>
<html><head><meta charset="utf-8"><meta name="color-scheme" content="light dark"><title>Dice</title>
<style>
  body { font: 14px system-ui, sans-serif; margin: 0; padding: 12px; }
  #dice { display: flex; gap: 8px; flex-wrap: wrap; margin: 8px 0; }
  .die { width: 44px; height: 44px; border: 2px solid; border-radius: 10px; display: grid; place-items: center; font-size: 18px; font-weight: 600; }
</style></head>
<body>
<div id="summary">Waiting for a roll…</div>
<div id="dice"></div>
<button id="again" disabled>Roll again</button>
<script type="module">
  // The in-frame client. Loading the prebuilt bundle from a CDN means no bundler in this project.
  import { App } from "https://unpkg.com/@modelcontextprotocol/ext-apps@1.7.5/dist/src/app-with-deps.js";
  const $ = (id) => document.getElementById(id);
  const app = new App({ name: "Dice View", version: "1.0.0" });
  let lastArgs = { sides: 6, count: 1 };
  const show = ({ structuredContent: sc, content }) => {
    $("summary").textContent = sc ? sc.count + "d" + sc.sides + " → total " + sc.total : (content?.[0]?.text ?? "?");
    $("dice").replaceChildren(...(sc?.rolls ?? []).map((n) => Object.assign(document.createElement("div"), { className: "die", textContent: n })));
    $("again").disabled = false;
  };
  // Set handlers before connect() so the first tool-input and tool-result notifications aren't missed.
  app.ontoolinput = ({ arguments: args }) => { if (args) lastArgs = { ...lastArgs, ...args }; };
  app.ontoolresult = show;                     // the host pushes the tool result here; draw it
  $("again").onclick = async () => show(await app.callServerTool({ name: "roll_dice", arguments: lastArgs }));
  await app.connect();                         // handshake with the host
</script>
</body></html>`;
```

If you change the installed `ext-apps` version, change the version in the `unpkg.com` URL to match.
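Nothing enforces that match for you, so a small check can catch drift. This is a minimal sketch, assuming the URL keeps the `unpkg.com/@modelcontextprotocol/ext-apps@<version>/` shape used above. `cdnVersionMatches` is a hypothetical helper, and `1.8.0` is only an example of a different version:

```js
// Hypothetical helper: compare the version pinned in the CDN URL with the installed version.
function cdnVersionMatches(html, installedVersion) {
  const match = html.match(/unpkg\.com\/@modelcontextprotocol\/ext-apps@([^/]+)\//);
  return match !== null && match[1] === installedVersion;
}

const cdnUrl = 'https://unpkg.com/@modelcontextprotocol/ext-apps@1.7.5/dist/src/app-with-deps.js';
console.log(cdnVersionMatches(cdnUrl, '1.7.5')); // true
console.log(cdnVersionMatches(cdnUrl, '1.8.0')); // false (example version)
```

To use it on your server, pass `DICE_HTML` and the `version` field from `node_modules/@modelcontextprotocol/ext-apps/package.json`.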

**3. Link the tool to the UI**

Inside `buildServer()`, replace the opening `server.registerTool(` with `registerAppTool(server,`, then make two additions, both highlighted: a `_meta.ui.resourceUri` entry that names the UI resource, and a `structuredContent` object in the result. The UI reads `structuredContent` to draw the dice, and the `content` text stays for hosts that don't render UI:

```js server.mjs {1-2,11,17-18} theme={null}
  registerAppTool(
    server,
    'roll_dice',
    {
      title: 'Roll dice',
      description: 'Roll `count` dice with `sides` sides each. Returns each roll and the total.',
      inputSchema: {
        sides: z.number().int().min(2).max(100).describe('Number of sides per die (2-100)'),
        count: z.number().int().min(1).max(10).default(1).describe('How many dice to roll (1-10)'),
      },
      _meta: { ui: { resourceUri: DICE_UI } }, // tells the host which resource renders this tool
    },
    async ({ sides, count }) => {
      const rolls = Array.from({ length: count }, () => 1 + Math.floor(Math.random() * sides));
      const total = rolls.reduce((a, b) => a + b, 0);
      return {
        content: [{ type: 'text', text: `Rolled ${count}d${sides}: [${rolls.join(', ')}] total=${total}` }], // text-only hosts read this
        structuredContent: { sides, count, rolls, total }, // the UI reads this
      };
    },
  );
```
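To see how the two fields are consumed, this sketch pulls the summary logic out of the UI's `show` function so it runs in Node without a browser. `summarize` is a hypothetical name and the rolls are fixed sample values:

```js
// Hypothetical helper mirroring show(): prefer structuredContent, fall back to the text block.
function summarize({ structuredContent: sc, content }) {
  if (sc) return `${sc.count}d${sc.sides} → total ${sc.total}`;
  return content?.[0]?.text ?? '?';
}

// Sample result in the shape the roll_dice handler returns.
const sampleResult = {
  content: [{ type: 'text', text: 'Rolled 2d6: [4, 5] total=9' }],
  structuredContent: { sides: 6, count: 2, rolls: [4, 5], total: 9 },
};

console.log(summarize(sampleResult)); // 2d6 → total 9
console.log(summarize({ content: sampleResult.content })); // Rolled 2d6: [4, 5] total=9
```

The fallback means the UI still shows something readable if a result arrives without `structuredContent`.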

**4. Register the UI resource**

Still inside `buildServer()`, before the existing `return server;`, register the resource that serves the HTML. An MCP App resource must have the MIME type `text/html;profile=mcp-app`, which the SDK exports as `RESOURCE_MIME_TYPE`. `registerAppResource` sets it when it registers the resource, and the highlighted `mimeType` line sets it on the content the callback returns.

The highlighted `csp` line tells the host's sandbox to allow scripts from `unpkg.com`. By default the frame runs only inline scripts and scripts from its own origin, so without this line the `App` import would be blocked. For production, either bundle the client script into the HTML, or serve it from your own origin and list only that origin in `resourceDomains`:

```js server.mjs {4,6} theme={null}
  registerAppResource(server, 'Dice view', DICE_UI, { description: 'Interactive view for roll_dice' }, async () => ({
    contents: [{
      uri: DICE_UI,
      mimeType: RESOURCE_MIME_TYPE,
      text: DICE_HTML,
      _meta: { ui: { csp: { resourceDomains: ['https://unpkg.com'] } } }, // let the sandbox load the App script
    }],
  }));
  return server;
```

Run `node --check server.mjs` to catch typos. It prints nothing when the file parses.
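The effect of `resourceDomains` can be approximated as an origin check. This is a simplified sketch, not how a browser evaluates a Content Security Policy: it compares exact origins and ignores wildcards and other directives. `scriptAllowed` and the `https://sandbox.example` origin are hypothetical:

```js
// Hypothetical helper: would an external script load, judging by origin alone?
function scriptAllowed(scriptUrl, frameOrigin, resourceDomains = []) {
  const { origin } = new URL(scriptUrl, frameOrigin); // relative URLs resolve against the frame
  return origin === frameOrigin || resourceDomains.includes(origin);
}

const frameOrigin = 'https://sandbox.example'; // placeholder for the host's sandbox origin
const appScript = 'https://unpkg.com/@modelcontextprotocol/ext-apps@1.7.5/dist/src/app-with-deps.js';

console.log(scriptAllowed(appScript, frameOrigin)); // false: unpkg.com isn't listed
console.log(scriptAllowed(appScript, frameOrigin, ['https://unpkg.com'])); // true
```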

### The complete file

For reference, this is `server.mjs` with every edit applied. Everything below `buildServer()` is unchanged from the first quickstart.

> [accordion] server.mjs with the MCP App added
>
> ```js server.mjs theme={null}
> import { McpServer } from '@modelcontextprotocol/sdk/server/mcp.js';
> import { StreamableHTTPServerTransport } from '@modelcontextprotocol/sdk/server/streamableHttp.js';
> import { createMcpExpressApp } from '@modelcontextprotocol/sdk/server/express.js';
> import { registerAppTool, registerAppResource, RESOURCE_MIME_TYPE } from '@modelcontextprotocol/ext-apps/server';
> import { z } from 'zod';
>
> const DICE_UI = 'ui://quickstart/dice'; // MCP App resources use the ui:// scheme
>
> const DICE_HTML = `<!DOCTYPE html>
> <html><head><meta charset="utf-8"><meta name="color-scheme" content="light dark"><title>Dice</title>
> <style>
>   body { font: 14px system-ui, sans-serif; margin: 0; padding: 12px; }
>   #dice { display: flex; gap: 8px; flex-wrap: wrap; margin: 8px 0; }
>   .die { width: 44px; height: 44px; border: 2px solid; border-radius: 10px; display: grid; place-items: center; font-size: 18px; font-weight: 600; }
> </style></head>
> <body>
> <div id="summary">Waiting for a roll…</div>
> <div id="dice"></div>
> <button id="again" disabled>Roll again</button>
> <script type="module">
>   // The in-frame client. Loading the prebuilt bundle from a CDN means no bundler in this project.
>   import { App } from "https://unpkg.com/@modelcontextprotocol/ext-apps@1.7.5/dist/src/app-with-deps.js";
>   const $ = (id) => document.getElementById(id);
>   const app = new App({ name: "Dice View", version: "1.0.0" });
>   let lastArgs = { sides: 6, count: 1 };
>   const show = ({ structuredContent: sc, content }) => {
>     $("summary").textContent = sc ? sc.count + "d" + sc.sides + " → total " + sc.total : (content?.[0]?.text ?? "?");
>     $("dice").replaceChildren(...(sc?.rolls ?? []).map((n) => Object.assign(document.createElement("div"), { className: "die", textContent: n })));
>     $("again").disabled = false;
>   };
>   // Set handlers before connect() so the first tool-input and tool-result notifications aren't missed.
>   app.ontoolinput = ({ arguments: args }) => { if (args) lastArgs = { ...lastArgs, ...args }; };
>   app.ontoolresult = show;                     // the host pushes the tool result here; draw it
>   $("again").onclick = async () => show(await app.callServerTool({ name: "roll_dice", arguments: lastArgs }));
>   await app.connect();                         // handshake with the host
> </script>
> </body></html>`;
>
> function buildServer() {
>   const server = new McpServer({ name: 'quickstart-server', version: '1.0.0' }); // the name Claude sees
>
>   registerAppTool(
>     server,
>     'roll_dice',
>     {
>       title: 'Roll dice',
>       description: 'Roll `count` dice with `sides` sides each. Returns each roll and the total.',
>       inputSchema: {
>         sides: z.number().int().min(2).max(100).describe('Number of sides per die (2-100)'),
>         count: z.number().int().min(1).max(10).default(1).describe('How many dice to roll (1-10)'),
>       },
>       _meta: { ui: { resourceUri: DICE_UI } }, // tells the host which resource renders this tool
>     },
>     async ({ sides, count }) => {
>       const rolls = Array.from({ length: count }, () => 1 + Math.floor(Math.random() * sides));
>       const total = rolls.reduce((a, b) => a + b, 0);
>       return {
>         content: [{ type: 'text', text: `Rolled ${count}d${sides}: [${rolls.join(', ')}] total=${total}` }], // text-only hosts read this
>         structuredContent: { sides, count, rolls, total }, // the UI reads this
>       };
>     },
>   );
>
>   registerAppResource(server, 'Dice view', DICE_UI, { description: 'Interactive view for roll_dice' }, async () => ({
>     contents: [{
>       uri: DICE_UI,
>       mimeType: RESOURCE_MIME_TYPE,
>       text: DICE_HTML,
>       _meta: { ui: { csp: { resourceDomains: ['https://unpkg.com'] } } }, // let the sandbox load the App script
>     }],
>   }));
>   return server;
> }
>
> // Streamable HTTP: every MCP message arrives as a POST to /mcp. Stateless, so each request gets a fresh server.
> const app = createMcpExpressApp(); // Express app with JSON parsing and localhost protection built in
> app.post('/mcp', async (req, res) => {
>   const server = buildServer();
>   const transport = new StreamableHTTPServerTransport({ sessionIdGenerator: undefined }); // undefined = no sessions
>   res.on('close', () => { transport.close(); server.close(); });
>   await server.connect(transport);
>   await transport.handleRequest(req, res, req.body);
> });
> const notAllowed = (req, res) => res.status(405).json({ jsonrpc: '2.0', error: { code: -32000, message: 'Method not allowed.' }, id: null });
> app.get('/mcp', notAllowed);
> app.delete('/mcp', notAllowed);
>
> const PORT = Number(process.env.PORT ?? 3000);
> app.listen(PORT, '127.0.0.1', (err) => { // Express 5 reports a taken port here instead of throwing
>   if (err) { console.error(`failed to listen on ${PORT}: ${err.message}`); process.exit(1); }
>   console.log(`quickstart-server listening on http://localhost:${PORT}/mcp`);
> });
> ```

## Check that the server advertises the UI

A host discovers the UI from the tool's `_meta` in the `tools/list` response and loads it with `resources/read`. Your server now answers both, and you can check them with `curl` before any host is involved.

**1. Restart the server**

In the terminal where the server runs, press `Ctrl+C` to stop it, then start it again from the `mcp-quickstart` folder so it picks up your edits:

```bash theme={null}
node server.mjs
```

It prints `quickstart-server listening on http://localhost:3000/mcp` as before.

**2. Check that the tool points at the UI**

In your second terminal, list the tools again:

```bash theme={null}
curl -sS -X POST http://localhost:3000/mcp \
  -H 'Content-Type: application/json' \
  -H 'Accept: application/json, text/event-stream' \
  -d '{"jsonrpc":"2.0","id":2,"method":"tools/list","params":{}}'
```

The `roll_dice` entry now ends with a `_meta` object naming the resource. The helper also writes the same URI under the legacy flat key `ui/resourceUri`. The rest of the entry is shortened to `...` here:

```text theme={null}
data: {"result":{"tools":[{"name":"roll_dice", ... ,"_meta":{"ui":{"resourceUri":"ui://quickstart/dice"},"ui/resourceUri":"ui://quickstart/dice"}}]},"jsonrpc":"2.0","id":2}
```
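To make this check from a script, parse the `data:` line and read the URI from either key. This minimal sketch assumes the response carries the whole JSON-RPC message on a single `data:` line, as in the output above. `parseDataLine` and `uiUriOf` are hypothetical helpers, and the sample entry keeps only the fields they read:

```js
// Hypothetical helper: parse the JSON on the first `data:` line of the response body.
function parseDataLine(body) {
  const line = body.split('\n').find((l) => l.startsWith('data:'));
  if (!line) throw new Error('no data: line in the response');
  return JSON.parse(line.slice('data:'.length));
}

// Hypothetical helper: prefer the nested key, fall back to the legacy flat key.
function uiUriOf(toolEntry) {
  return toolEntry._meta?.ui?.resourceUri ?? toolEntry._meta?.['ui/resourceUri'];
}

const listBody = 'data: {"result":{"tools":[{"name":"roll_dice","_meta":{"ui":{"resourceUri":"ui://quickstart/dice"},"ui/resourceUri":"ui://quickstart/dice"}}]},"jsonrpc":"2.0","id":2}';
const rollDice = parseDataLine(listBody).result.tools.find((t) => t.name === 'roll_dice');
console.log(uiUriOf(rollDice)); // ui://quickstart/dice
```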

**3. Read the UI resource**

Fetch the resource the way a host does, by its `ui://` URI:

```bash theme={null}
curl -sS -X POST http://localhost:3000/mcp \
  -H 'Content-Type: application/json' \
  -H 'Accept: application/json, text/event-stream' \
  -d '{"jsonrpc":"2.0","id":4,"method":"resources/read","params":{"uri":"ui://quickstart/dice"}}'
```

The reply carries the MCP App MIME type and your HTML as `text`, shortened here after the opening tags:

```text theme={null}
data: {"result":{"contents":[{"uri":"ui://quickstart/dice","mimeType":"text/html;profile=mcp-app","text":"<!DOCTYPE html>\n<html><head><meta charset=\"utf-8\"> ...
```
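The long escaped HTML makes this reply hard to scan by eye. This sketch checks the parsed `result` object for the URI, the MIME type, and non-empty HTML. `checkUiResource` is a hypothetical helper and its checks are a starting point, not the full set a host applies:

```js
// Hypothetical helper: list problems found in a resources/read result (empty array = none found).
function checkUiResource(result, uri) {
  const item = result.contents?.find((c) => c.uri === uri);
  if (!item) return [`no content for ${uri}`];
  const problems = [];
  if (item.mimeType !== 'text/html;profile=mcp-app') problems.push(`unexpected mimeType: ${item.mimeType}`);
  if (typeof item.text !== 'string' || item.text.trim() === '') problems.push('missing HTML text');
  return problems;
}

// Sample result with shortened placeholder HTML.
const readResult = {
  contents: [{ uri: 'ui://quickstart/dice', mimeType: 'text/html;profile=mcp-app', text: '<!DOCTYPE html><html></html>' }],
};
console.log(checkUiResource(readResult, 'ui://quickstart/dice')); // []
```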

**4. Call the tool and see the structured result**

Call `roll_dice` once more:

```bash theme={null}
curl -sS -X POST http://localhost:3000/mcp \
  -H 'Content-Type: application/json' \
  -H 'Accept: application/json, text/event-stream' \
  -d '{"jsonrpc":"2.0","id":5,"method":"tools/call","params":{"name":"roll_dice","arguments":{"sides":6,"count":4}}}'
```

The result has both the text block and the `structuredContent` object the UI draws from. The rolls are random, so your numbers will differ:

```text theme={null}
data: {"result":{"content":[{"type":"text","text":"Rolled 4d6: [1, 3, 1, 2] total=7"}],"structuredContent":{"sides":6,"count":4,"rolls":[1,3,1,2],"total":7}},"jsonrpc":"2.0","id":5}
```
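Because each call returns different rolls, an automated check can't compare against fixed output, but it can test the properties every result should have. This is a minimal sketch with a hypothetical `isValidRoll` helper, run on the `structuredContent` shown above:

```js
// Hypothetical helper: one roll per die, each within range, and a total that adds up.
function isValidRoll({ sides, count, rolls, total }) {
  return rolls.length === count
    && rolls.every((n) => Number.isInteger(n) && n >= 1 && n <= sides)
    && rolls.reduce((a, b) => a + b, 0) === total;
}

console.log(isValidRoll({ sides: 6, count: 4, rolls: [1, 3, 1, 2], total: 7 })); // true
console.log(isValidRoll({ sides: 6, count: 4, rolls: [1, 3, 1, 7], total: 12 })); // false: 7 exceeds 6 sides
```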

Claude Code still works with the server after these edits, as a text-only client: `claude mcp list` shows `quickstart` connected, and the same `claude -p` prompt from the first quickstart calls the tool and reports the rolls. One difference shows up in the `stream-json` output: because the tool now returns `structuredContent`, the `tool_result` Claude receives is that JSON object as a string, such as `{"sides":20,"count":3,"rolls":[7,11,12],"total":30}`, rather than your `content` text.
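If you have a script that reads the total out of that `tool_result`, it may need to accept both forms. This sketch assumes you've already extracted the result as a string, and `totalFrom` is a hypothetical helper:

```js
// Hypothetical helper: read the total from either the JSON string or the `content` text.
function totalFrom(toolResult) {
  try {
    const total = JSON.parse(toolResult)?.total;
    if (typeof total === 'number') return total;
  } catch {
    // Not JSON, so fall through to the text format.
  }
  const match = toolResult.match(/total=(\d+)/);
  return match ? Number(match[1]) : null;
}

console.log(totalFrom('{"sides":20,"count":3,"rolls":[7,11,12],"total":30}')); // 30
console.log(totalFrom('Rolled 3d20: [7, 11, 12] total=30')); // 30
```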

## See the UI render in Claude

Rendering the UI takes a host that supports MCP Apps, such as the Claude desktop app. Claude Code calls the tool as text and doesn't render the UI. When you add a server by its URL on claude.ai or in the desktop app, Claude connects to it from Anthropic's infrastructure over the internet, so a `localhost` address isn't reachable that way. To see an MCP App render, take one of these routes:

* **Host this server and add it as a custom connector**: give the server a public HTTPS URL, or expose it through a tunnel while you iterate, as [Test a local server](/docs/connectors/building/testing#test-a-local-server) describes. As written, the server listens only on `127.0.0.1` and has localhost protection on, so you may need to adjust those settings for the hostname you serve from. Then [add it by URL](/docs/connectors/custom/add-unlisted#add-a-connector-by-url), turn the connector on in a chat, and ask Claude to roll dice. If the tool runs but no UI appears, [Troubleshoot MCP Apps](/docs/connectors/building/mcp-apps/troubleshooting) lists what to check
* **Run a finished example locally in Claude Desktop**: [Try an example MCP App in Claude Desktop](/docs/connectors/building/mcp-apps/getting-started#try-an-example-mcp-app-in-claude-desktop) connects one of the SDK's example servers through the desktop app's configuration file, with nothing to host

Before you host this server for other people, add authentication, because as written it lets anyone who can reach it call its tools. [Authentication for connectors](/docs/connectors/building/authentication) covers the options.

## Next steps

* [What an MCP App can do in Claude](/docs/connectors/building/mcp-apps/getting-started#what-an-mcp-app-can-do-in-claude): show the UI in the side panel or full screen, let Claude call tools in it, and more
* [Design guidelines](/docs/connectors/building/mcp-apps/design-guidelines): choose a display mode and use Claude's style variables so the UI looks native in the conversation
* [Set `ui.domain` for Claude](/docs/connectors/building/mcp-apps/getting-started#set-ui-domain-for-claude): let conversations share one sandbox origin, which the UI needs if it runs its own OAuth flow
* [Troubleshoot MCP Apps](/docs/connectors/building/mcp-apps/troubleshooting): open developer tools in Claude and fix a UI that doesn't appear
* [Submit a connector](/docs/connectors/building/submission): list the server in the directory, including the screenshots an MCP App listing needs