# Send messages to Claude from your MCP App
Source: https://claude.com/docs/connectors/building/mcp-apps/send-messages

Send a message from your MCP App's view to Claude with app.sendMessage. Handle each result, and keep messages within what Claude accepts.

You can send Claude a message from your [MCP App](/docs/connectors/building/mcp-apps/getting-started) when a user acts in the app and needs Claude to do something. For example, in a shopping list app, a user clicks a button to ask Claude to plan dinners from the list.

Claude acts on a message only with the user's agreement. Unless the user has already agreed to your app's messages, they agree either by allowing the message or by sending it themselves from their message box.

> [!NOTE]
>
> This page is for developers whose MCP App already renders in Claude. If you don't have an MCP App yet, start with [Add an interactive UI to your MCP server](/docs/connectors/building/mcp-apps/quickstart).

## Send a message from a view

A view is one rendered instance of your app's UI in Claude.

To send Claude a message, call [`app.sendMessage`](https://modelcontextprotocol.github.io/ext-apps/api/classes/app.App.html#sendmessage) in the view's script. Claude receives the call as a `ui/message` request. Pass these fields:

* **`role`**: set it to `"user"`
* **`content`**: set it to an array of `text` blocks that hold the message

Send the message when the user clicks or presses a key in the view, not when the view loads, so that the user expects what follows.

This sample is the script for a view that shows a shopping list. It sends a message when the user clicks a button. To run the sample, add `<button id="plan">` and an element with `id="status"` to the view's HTML.

```ts theme={null}
import { App } from "@modelcontextprotocol/ext-apps";

const app = new App({ name: "Shopping list", version: "1.0.0" });
await app.connect();

const button = document.querySelector("#plan");
const status = document.querySelector("#status");

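// Send only in response to a user action, not when the view loads.
button?.addEventListener("click", async () => {
  // Shown for a result with no error, which doesn't reveal the user's decision.
  let message = "Continue in the conversation.";
  try {
    const { isError } = await app.sendMessage({
      role: "user",
      content: [
        { type: "text", text: "Plan three dinners from this shopping list: milk, eggs, rice, and spinach." }
      ]
    });
    if (isError) {
      // The message wasn't accepted.
      message = "Claude didn't take the request.";
    }
  } catch {
    // The promise rejected. Claude might still have the message, so don't report it as unsent.
    message = "The request couldn't be confirmed.";
  }
  if (status) {
    status.textContent = message;
  }
});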
```

To test the sample, click the button in Claude. Unless you've already agreed to this app's messages, Claude does one of the following after it accepts the message:

* Asks you to allow the message
* Places the text in your message box, ready to send

## Write a message that the user can agree to

Write the message as a request that the user can read and agree to. Put everything that Claude needs in the message itself.

Two behaviors affect what the user sees in the message box:

* **Caution**: when Claude fills the message box with your view's text, a caution can appear above the box. The caution opens with "Use caution before running this prompt."
* **Existing draft**: Claude doesn't replace a draft that the user already has in the message box unless they agree
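One way to keep a message self-contained is to build its text from the data the view currently shows. The following is a minimal sketch for the shopping list example. The `buildPlanRequest` helper and its parameters are hypothetical names, not part of the MCP Apps SDK.

```ts
// Hypothetical helper: turns the view's current list into a self-contained request.
function buildPlanRequest(items: string[], dinners: number): string {
  // Trim each entry and drop blank ones so that the request has no empty items.
  const names = items.map((item) => item.trim()).filter((item) => item !== "");
  if (names.length === 0) {
    throw new Error("The shopping list is empty.");
  }
  // Name every item in the text so that the request makes sense without the view.
  return `Plan ${dinners} dinners from this shopping list: ${names.join(", ")}.`;
}

const planText = buildPlanRequest(["milk", " eggs ", "", "rice", "spinach"], 3);
// planText is "Plan 3 dinners from this shopping list: milk, eggs, rice, spinach."
```

Pass the returned string as the `text` of a `text` block. Because the items appear in the request, the user can read exactly what they're agreeing to.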

## Handle the result of `app.sendMessage`

In the view's script, handle an error result, a result with no error, and a rejected promise, as the sample does:

* **`isError: true`**: treat the message as not accepted
* **A result with no error**: you can receive this result before the user agrees, and you can't learn their decision from it. Don't treat it as evidence that Claude read the message.
* **A rejected promise**: the promise rejects when the [MCP Apps SDK](https://modelcontextprotocol.github.io/ext-apps/api/index.html) stops waiting, after 60 seconds by default. Don't tell the user that the message wasn't sent, because Claude can still have the message after the SDK stops waiting.

If you send a malformed request, the promise rejects or the result has `isError: true`.
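If several controls send messages, you can map the three cases to status text in one place. The following is a minimal sketch: `SendOutcome`, `classifySend`, and `STATUS_TEXT` are hypothetical names, and the result type is reduced to the `isError` field, the only one this sketch reads.

```ts
// Hypothetical names for the three cases that a view can observe.
type SendOutcome = "not-accepted" | "no-error" | "unconfirmed";

// Assumption: the result type is reduced to the one field that this sketch reads.
type SendCall = () => Promise<{ isError?: boolean }>;

// Hypothetical helper: runs the call once and never retries it.
async function classifySend(send: SendCall): Promise<SendOutcome> {
  try {
    const { isError } = await send();
    return isError ? "not-accepted" : "no-error";
  } catch {
    // Covers both a timeout and a malformed request that rejects.
    return "unconfirmed";
  }
}

// No entry claims that Claude read the message or that it wasn't sent.
const STATUS_TEXT: Record<SendOutcome, string> = {
  "not-accepted": "Claude didn't take the request.",
  "no-error": "Continue in the conversation.",
  "unconfirmed": "The request couldn't be confirmed."
};
```

Wrap the real call in a function, for example `classifySend(() => app.sendMessage({ role: "user", content }))`, and show the matching `STATUS_TEXT` entry. There's no "agreed" outcome, because the result doesn't carry the user's decision.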

Keep the control that sends the message usable, so that the user can try again.
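If you disable the control while a request is pending, enable it again whatever the result. The following is a minimal sketch that assumes you want at most one pending request per control. `Toggleable` and `oneAtATime` are hypothetical names, not part of the MCP Apps SDK.

```ts
// Hypothetical type: any control with a `disabled` flag, such as an HTMLButtonElement.
interface Toggleable {
  disabled: boolean;
}

// Hypothetical helper: returns a handler that allows one pending request at a time.
function oneAtATime(control: Toggleable, send: () => Promise<void>): () => Promise<void> {
  return async () => {
    // Ignore calls that arrive while the control is disabled.
    if (control.disabled) {
      return;
    }
    control.disabled = true;
    try {
      await send();
    } finally {
      // Runs whether `send` resolves or rejects, so the user can try again.
      control.disabled = false;
    }
  };
}
```

Pass the returned function to `addEventListener("click", ...)`, and handle errors and status text inside `send`. With this design the control can stay disabled until the SDK stops waiting, so leave the guard out if that delay doesn't suit your view.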

## Messages that Claude accepts

If you break a length or character rule, Claude can refuse the message.

* **Content**: send `text` blocks that aren't blank. Claude refuses a blank message, and can refuse a message that contains any other kind of block.
* **Length**: send at most 8,000 characters. To count them, add up the characters in all blocks, then add one for each block after the first.
* **Invisible characters**: leave out invisible characters, such as soft hyphens and zero-width spaces, unless Claude recognizes them as part of an emoji or a writing system. Persian, Hindi, and Thai are examples of such writing systems.
* **Line breaks**: use at most three consecutive line breaks
* **Spaces and tabs**: use at most 64 consecutive spaces or tabs
* **Pace**: send a message when the user acts, not on a timer, and don't retry in code
  * If you send messages quickly one after another, Claude can refuse them.
  * After the user declines a message, Claude can refuse later messages for a short time.
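You can check most of these rules in the view before you send. The following is a minimal sketch, not Claude's own validation, and `findProblems` is a hypothetical name. As the length rule says, each block after the first adds one character to the count. The sketch counts characters with JavaScript's `length`, and it looks for runs of line breaks or spaces within each block. It detects only the two invisible characters named in the rules.

```ts
const MAX_CHARACTERS = 8000;

// Hypothetical helper: takes the text of each block and lists the rules that it might break.
function findProblems(texts: string[]): string[] {
  const problems: string[] = [];

  if (texts.length === 0 || texts.some((text) => text.trim() === "")) {
    problems.push("blank");
  }

  // `length` counts UTF-16 code units, which is never fewer than the code points.
  const characters = texts.reduce((sum, text) => sum + text.length, 0);
  // Each block after the first adds one to the count.
  if (characters + Math.max(texts.length - 1, 0) > MAX_CHARACTERS) {
    problems.push("length");
  }

  // Soft hyphen (U+00AD) and zero-width space (U+200B) only. This isn't a complete list.
  if (texts.some((text) => /[\u00AD\u200B]/.test(text))) {
    problems.push("invisible characters");
  }

  // Treat CRLF and CR as one line break each, then look for four or more in a row.
  if (texts.some((text) => /\n{4}/.test(text.replace(/\r\n?/g, "\n")))) {
    problems.push("line breaks");
  }

  // Look for 65 or more consecutive spaces or tabs.
  if (texts.some((text) => /[ \t]{65}/.test(text))) {
    problems.push("spaces and tabs");
  }

  return problems;
}

const valid = findProblems(["Plan three dinners.", "milk, eggs"]); // []
const invalid = findProblems(["a\n\n\n\nb"]); // ["line breaks"]
```

An empty array doesn't guarantee that Claude accepts the message, so still handle `isError`. The check can also flag text that Claude accepts, such as a zero-width space that Claude recognizes as part of a writing system.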

## Next steps

* [Let Claude call tools in your MCP App](/docs/connectors/building/mcp-apps/app-tools): let Claude change what the user has open in the view
* [Supersede older widget instances](/docs/connectors/building/mcp-apps/instance-supersession): stop an older copy of your app from sending messages
* [Design guidelines](/docs/connectors/building/mcp-apps/design-guidelines#interaction-patterns): decide which interactions belong in the app and which in the conversation
* [Troubleshoot MCP Apps](/docs/connectors/building/mcp-apps/troubleshooting): open developer tools to inspect the view's requests