# Blend your MCP App with Claude's theme
Source: https://claude.com/docs/connectors/building/mcp-apps/transparent-theming

Make your MCP App's background transparent and style it with Claude's host style variables so it blends into the conversation in light and dark mode.

Claude renders MCP Apps inside a sandboxed iframe, and every frame between your widget and the chat surface already has a transparent background so the conversation can show through. If you leave your own background transparent and style text and borders with the host's [style variables](/docs/connectors/building/mcp-apps/design-guidelines#style-variables), your app looks like part of the conversation rather than an embedded box. It also follows the user's light or dark mode automatically.

This page is for developers who already have an MCP App rendering in Claude and want it to match the host theme. The snippets assume you have registered a UI resource and created an `App` instance from `@modelcontextprotocol/ext-apps`. If you haven't, start with the [SDK Quickstart](https://modelcontextprotocol.github.io/ext-apps/api/documents/Quickstart.html). To match the host theme, [let the host background show through](#let-the-host-background-show-through), then [apply the host style variables](#apply-the-host-style-variables) at runtime.

## Let the host background show through

Because Claude's own frames are already transparent, the conversation shows through as long as your document doesn't paint over it. Leave the body background unpainted, declare `color-scheme`, and request a borderless frame.

### Don't paint a body background

Any opaque background on `<html>` or `<body>` hides the chat surface behind it. Explicitly set both to `transparent`:

```css theme={null}
html,
body {
  margin: 0;
  background: transparent;
}
```
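
A CSS reset or component library can repaint these elements after your rule runs, so a development-time check can help. This is a minimal sketch, not part of the SDK: `isTransparent` and `findPaintedElements` are hypothetical helpers, and they assume the browser reports computed colors in `rgb()` or `rgba()` form.

```ts
// Hypothetical helper: true when a computed background-color paints nothing.
function isTransparent(color: string): boolean {
  const value = color.trim();
  if (value === "transparent") return true;
  // Assumption: rgba(r, g, b, a) serialization. Any other syntax is treated as painted.
  const match = /^rgba\(\s*[\d.]+,\s*[\d.]+,\s*[\d.]+,\s*([\d.]+)\s*\)$/.exec(value);
  return match !== null && Number(match[1]) === 0;
}

// Hypothetical helper: lists the elements whose background color is not fully transparent.
function findPaintedElements(backgrounds: Record<string, string>): string[] {
  return Object.entries(backgrounds)
    .filter(([, color]) => !isTransparent(color))
    .map(([element]) => element);
}

const painted = findPaintedElements({
  html: "rgba(0, 0, 0, 0)",
  body: "rgb(255, 255, 255)",
});
console.log(painted.join(", ")); // prints "body"
```

In the widget, pass `getComputedStyle(document.documentElement).backgroundColor` and `getComputedStyle(document.body).backgroundColor` as the two values. The check covers `background-color` only, so a `background-image` needs a separate look.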

### Declare `color-scheme` in your document head

When an iframe document's [`color-scheme`](https://developer.mozilla.org/docs/Web/CSS/color-scheme) differs from the embedding page's, the browser paints an opaque canvas backdrop behind it: white for a light scheme, near-black for a dark one. Declaring both schemes opts your document into whichever mode the host is in, so the browser drops the backdrop and the CSS [`light-dark()`](https://developer.mozilla.org/docs/Web/CSS/color_value/light-dark) values in Claude's tokens resolve correctly:

```html theme={null}
<meta name="color-scheme" content="light dark" />
```
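
The backdrop rule can be modeled as a small decision function. This is a simplified sketch of the behavior, not browser code: `hasOpaqueBackdrop` is a hypothetical name, and it assumes a document that declares no scheme renders as light and that the iframe's preferred scheme follows the host.

```ts
type Scheme = "light" | "dark";

// Hypothetical model: does the browser paint an opaque canvas behind the iframe?
function hasOpaqueBackdrop(host: Scheme, declared: Scheme[]): boolean {
  // Assumption: no color-scheme declaration behaves like "light".
  const supported: Scheme[] = declared.length > 0 ? declared : ["light"];
  // Assumption: the document adopts the host's scheme if it supports it, else its first listed scheme.
  const used = supported.includes(host) ? host : supported[0];
  return used !== host;
}

console.log(hasOpaqueBackdrop("light", [])); // false
console.log(hasOpaqueBackdrop("dark", [])); // true
console.log(hasOpaqueBackdrop("dark", ["light", "dark"])); // false
```

Under this model, a missing tag goes unnoticed in light mode and only shows up as an opaque box in dark mode, so test both.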

### Request a borderless frame

Set [`prefersBorder: false`](https://modelcontextprotocol.github.io/ext-apps/api/interfaces/app.McpUiResourceMeta.html#prefersborder) in your UI resource's [`_meta.ui`](https://modelcontextprotocol.github.io/ext-apps/api/interfaces/app.McpUiResourceMeta.html) object so the host doesn't wrap your widget in its own bordered card. Claude web's default is already borderless, but other hosts differ, so being explicit keeps your app portable. Register the resource with [`registerAppResource`](https://modelcontextprotocol.github.io/ext-apps/api/functions/server-helpers.registerAppResource.html):

```ts theme={null}
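import { readFile } from "node:fs/promises";
import { McpServer } from "@modelcontextprotocol/sdk/server/mcp.js";
import {
  registerAppResource,
  RESOURCE_MIME_TYPE,
} from "@modelcontextprotocol/ext-apps/server";

// Reuse your existing server instance if you already have one.
const server = new McpServer({ name: "my-app", version: "1.0.0" });
// Hypothetical path: point this at your own build output.
const widgetHtml = await readFile("dist/widget.html", "utf8");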

registerAppResource(server, "My Widget", "ui://my-app/widget.html", {}, async () => ({
  contents: [
    {
      uri: "ui://my-app/widget.html",
      mimeType: RESOURCE_MIME_TYPE,
      text: widgetHtml, // the bundled HTML string of your widget; see the SDK Quickstart
      _meta: {
        ui: {
          prefersBorder: false,
          // lets applyHostFonts load Anthropic Sans; see "Allow the host font origin in your CSP"
          csp: { resourceDomains: ["https://assets.claude.ai"] },
        },
      },
    },
  ],
}));
```
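
To see why the explicit `false` matters, consider how a host might interpret the field. This is a sketch under the assumption that a host honors `prefersBorder` when it is set and uses its own default when it is omitted; `drawsBorder` and `hostDefault` are hypothetical names.

```ts
// Hypothetical host-side logic: an explicit preference wins, otherwise the host default applies.
function drawsBorder(prefersBorder: boolean | undefined, hostDefault: boolean): boolean {
  return prefersBorder ?? hostDefault;
}

// Omitted: the result depends on which host renders the widget.
console.log(drawsBorder(undefined, false)); // false
console.log(drawsBorder(undefined, true)); // true

// Explicit: borderless even on a host that draws borders by default.
console.log(drawsBorder(false, true)); // false
```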

## Apply the host style variables

Claude passes a [`hostContext`](https://modelcontextprotocol.github.io/ext-apps/api/interfaces/app.McpUiHostContext.html) object to your widget during the [`connect()`](https://modelcontextprotocol.github.io/ext-apps/api/classes/app.App.html#connect) handshake. The fields relevant to theming are:

| Field | Contents |
| :- | :- |
| `theme` | `"light"` or `"dark"` |
| `styles.variables` | CSS custom properties: `--color-background-*`, `--color-text-*`, `--color-border-*`, `--color-ring-*`, `--font-*`, `--border-radius-*`, `--border-width-*` |
| `styles.css.fonts` | `@font-face` rules for Anthropic Sans, served from `https://assets.claude.ai` |

The [Style variables](/docs/connectors/building/mcp-apps/design-guidelines#style-variables) section of the design guidelines lists every variable and its light- and dark-mode value.
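
The following sketch shows how those fields nest. `ThemingContext` is a hypothetical, trimmed-down stand-in for `McpUiHostContext`, `variablesWithPrefix` is a hypothetical helper, and the values are placeholders rather than what Claude actually sends.

```ts
// Hypothetical subset of McpUiHostContext covering only the theming fields.
interface ThemingContext {
  theme?: "light" | "dark";
  styles?: {
    variables?: Record<string, string>;
    css?: { fonts?: string };
  };
}

// Placeholder values for illustration only.
const sample: ThemingContext = {
  theme: "dark",
  styles: {
    variables: {
      "--color-text-primary": "light-dark(#141413, #faf9f5)",
      "--font-sans": "system-ui, sans-serif",
      "--border-radius-md": "8px",
      "--border-width-regular": "0.5px",
    },
    css: { fonts: "/* host-provided @font-face rules */" },
  },
};

// Hypothetical helper: lists the variable names in one family, such as "--color-text-".
function variablesWithPrefix(ctx: ThemingContext, prefix: string): string[] {
  return Object.keys(ctx.styles?.variables ?? {}).filter((key) => key.startsWith(prefix));
}

console.log(variablesWithPrefix(sample, "--border-").join(", "));
// prints "--border-radius-md, --border-width-regular"
```

Treating each field as optional keeps the widget working on hosts that send only some of them.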

### Read `hostContext` and listen for changes

The [`App`](https://modelcontextprotocol.github.io/ext-apps/api/classes/app.App.html) class exposes the initial context via [`getHostContext()`](https://modelcontextprotocol.github.io/ext-apps/api/classes/app.App.html#gethostcontext) once `connect()` resolves, and delivers subsequent updates, such as the user toggling dark mode, through the [`hostcontextchanged`](https://modelcontextprotocol.github.io/ext-apps/api/types/app.AppEventMap.html) event. Register the listener before you connect so you don't miss an early update.

The SDK provides helpers that do the DOM work for you, plus React hooks that connect the app and apply the styles:

* [`applyDocumentTheme(theme)`](https://modelcontextprotocol.github.io/ext-apps/api/functions/app.applyDocumentTheme.html) sets `<html data-theme>` and the root `color-scheme`, so `[data-theme="dark"]` selectors and `light-dark()` values resolve correctly
* [`applyHostStyleVariables(variables)`](https://modelcontextprotocol.github.io/ext-apps/api/functions/app.applyHostStyleVariables.html) writes every entry in `styles.variables` onto `:root` as a CSS custom property
* [`applyHostFonts(fontCss)`](https://modelcontextprotocol.github.io/ext-apps/api/functions/app.applyHostFonts.html) injects the host's `@font-face` rules once
* [`useApp(options)`](https://modelcontextprotocol.github.io/ext-apps/api/functions/_modelcontextprotocol_ext-apps_react.useApp.html) creates and connects the `App` instance for you in React
* [`useHostStyles(app, hostContext)`](https://modelcontextprotocol.github.io/ext-apps/api/functions/_modelcontextprotocol_ext-apps_react.useHostStyles.html) applies the theme, variables, and fonts and re-applies on `hostcontextchanged`
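
The DOM work described for the first three helpers can be sketched roughly as follows. These are hypothetical stand-ins written from the descriptions above, not the SDK's source: `RootLike`, `setTheme`, `setVariables`, and `createFontInjector` are all assumed names. Use the SDK helpers in a real widget.

```ts
// Hypothetical interface: the part of document.documentElement these sketches need.
interface RootLike {
  setAttribute(attribute: string, value: string): void;
  style: { setProperty(property: string, value: string): void };
}

// Stand-in for applyDocumentTheme: sets data-theme and the root color-scheme.
function setTheme(root: RootLike, theme: "light" | "dark"): void {
  root.setAttribute("data-theme", theme);
  root.style.setProperty("color-scheme", theme);
}

// Stand-in for applyHostStyleVariables: writes each entry as a custom property on the root.
function setVariables(root: RootLike, variables: Record<string, string>): void {
  for (const [property, value] of Object.entries(variables)) {
    root.style.setProperty(property, value);
  }
}

// Stand-in for applyHostFonts: forwards the font CSS on the first call and ignores later calls.
function createFontInjector(appendStyle: (css: string) => void): (fontCss: string) => void {
  let injected = false;
  return (fontCss) => {
    if (injected) return;
    appendStyle(fontCss);
    injected = true;
  };
}
```

Each operation is safe to repeat with the same input, which is why you can run all three on every context change without tracking what was already applied.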

Keep the `<meta name="color-scheme">` tag in your document head even though `applyDocumentTheme` also sets `color-scheme` at runtime. The tag covers the first paint before your script runs and prevents an opaque-backdrop flash.

These examples, one in plain TypeScript and one in React, apply the theme, variables, and fonts on connect and again on every host context change:

```ts TypeScript theme={null}
import {
  App,
  applyDocumentTheme,
  applyHostFonts,
  applyHostStyleVariables,
  type McpUiHostContext,
} from "@modelcontextprotocol/ext-apps";

function applyHostContext(ctx: Partial<McpUiHostContext>) {
  if (ctx.theme) applyDocumentTheme(ctx.theme);
  if (ctx.styles?.variables) applyHostStyleVariables(ctx.styles.variables);
  if (ctx.styles?.css?.fonts) applyHostFonts(ctx.styles.css.fonts);
}

const app = new App({ name: "my-app", version: "1.0.0" });

// Updates carry only the fields that changed.
app.addEventListener("hostcontextchanged", (changed) => applyHostContext(changed));

await app.connect();
const initial = app.getHostContext();
if (initial) applyHostContext(initial);
```

```tsx React theme={null}
import { useApp, useHostStyles } from "@modelcontextprotocol/ext-apps/react";

function Widget() {
  const { app } = useApp({
    appInfo: { name: "my-app", version: "1.0.0" },
    capabilities: {},
  });
  // Applies the theme, CSS variables, and fonts, and re-applies them on hostcontextchanged.
  useHostStyles(app, app?.getHostContext());
  return <div className="card">…</div>;
}
```
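
Because updates carry only the fields that changed, any copy of the context you keep yourself should merge them rather than replace the whole object. This minimal sketch uses a hypothetical `HostTheme` type and `mergeContext` helper.

```ts
// Hypothetical subset of McpUiHostContext.
interface HostTheme {
  theme?: "light" | "dark";
  styles?: { variables?: Record<string, string> };
}

// Shallow merge.
function mergeContext(current: HostTheme, changed: Partial<HostTheme>): HostTheme {
  return { ...current, ...changed };
}

// Placeholder initial context.
let tracked: HostTheme = {
  theme: "light",
  styles: { variables: { "--border-radius-md": "8px" } },
};

// The user toggles dark mode and the update contains only `theme`.
tracked = mergeContext(tracked, { theme: "dark" });

console.log(tracked.theme); // prints "dark"
console.log(tracked.styles?.variables?.["--border-radius-md"]); // prints "8px"
```

Assigning the update directly (`tracked = changed`) would drop `styles` on the first theme toggle.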

### Reference the variables in your CSS

Once the variables are on `:root`, reference them directly. Provide fallbacks so the widget is still readable when rendered outside a host:

```css theme={null}
body {
  font-family: var(--font-sans, system-ui, sans-serif);
  color: var(--color-text-primary, light-dark(#141413, #faf9f5));
}
.card {
  border: var(--border-width-regular, 0.5px) solid var(--color-border-primary);
  border-radius: var(--border-radius-md, 8px);
}
```

> [!NOTE]
>
> Claude's token values use CSS `light-dark()`, so once `applyDocumentTheme` has set the root `color-scheme`, every `--color-*` variable resolves to the right variant without any `[data-theme]` selectors on your side.
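
The browser resolves a color token in two steps: `var()` picks the host value or your fallback, then `light-dark()` picks the variant for the active scheme. This sketch models those steps for illustration only; `resolveLightDark` and `resolveToken` are hypothetical names, and the parser assumes at most one outer `light-dark()` call per value.

```ts
type Scheme = "light" | "dark";

// Hypothetical model of light-dark(): first argument for light, second for dark.
function resolveLightDark(value: string, scheme: Scheme): string {
  const prefix = "light-dark(";
  if (!value.startsWith(prefix) || !value.endsWith(")")) return value;
  const args = value.slice(prefix.length, -1);
  let depth = 0;
  for (let i = 0; i < args.length; i++) {
    if (args[i] === "(") depth++;
    else if (args[i] === ")") depth--;
    else if (args[i] === "," && depth === 0) {
      // Split on the top-level comma only, so rgba(...) arguments stay intact.
      return (scheme === "light" ? args.slice(0, i) : args.slice(i + 1)).trim();
    }
  }
  return value;
}

// Hypothetical model of var(--property, fallback) followed by light-dark() resolution.
function resolveToken(
  variables: Record<string, string | undefined>,
  property: string,
  fallback: string,
  scheme: Scheme,
): string {
  return resolveLightDark(variables[property] ?? fallback, scheme);
}

// Outside a host no variables are set, so the fallback is used.
const textFallback = "light-dark(#141413, #faf9f5)";
console.log(resolveToken({}, "--color-text-primary", textFallback, "light")); // prints "#141413"
console.log(resolveToken({}, "--color-text-primary", textFallback, "dark")); // prints "#faf9f5"
```

Writing the fallback itself as `light-dark()` keeps the text readable in both modes even when no host variables arrive.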

### Allow the host font origin in your CSP

For the `@font-face` rules that `applyHostFonts` injects to load their font files, your resource's [`_meta.ui.csp`](https://modelcontextprotocol.github.io/ext-apps/api/interfaces/app.McpUiResourceMeta.html#csp) allowlist must include `https://assets.claude.ai` in [`resourceDomains`](https://modelcontextprotocol.github.io/ext-apps/api/interfaces/app.McpUiResourceCsp.html#resourcedomains), as the [`registerAppResource` snippet](#request-a-borderless-frame) shows. Besides allowing fonts, `resourceDomains` adds the listed origins to `script-src` and `style-src`, so limit it to origins you trust to serve executable code. Prefer bundling third-party fonts into your widget over allowlisting public CDNs.
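
The following sketch shows why adding a font CDN widens more than font loading. It is a simplified model, not the policy Claude generates: `buildResourceCsp` is a hypothetical function, it covers only three directives and omits any sources the host adds itself, and `https://cdn.example.com` is a placeholder origin.

```ts
// Assumption: only these three directives are modeled; a real host policy has more.
const RESOURCE_DIRECTIVES = ["font-src", "script-src", "style-src"];

// Hypothetical model: every listed origin is added to every resource directive.
function buildResourceCsp(resourceDomains: string[]): string {
  const sources = resourceDomains.length > 0 ? resourceDomains.join(" ") : "'none'";
  return RESOURCE_DIRECTIVES.map((directive) => `${directive} ${sources}`).join("; ");
}

// Placeholder CDN added only for a font, but it lands in script-src as well.
const policy = buildResourceCsp(["https://assets.claude.ai", "https://cdn.example.com"]);
console.log(policy.split("; ")[1]);
// prints "script-src https://assets.claude.ai https://cdn.example.com"
```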

## Next steps

* [Style variables](/docs/connectors/building/mcp-apps/design-guidelines#style-variables): the full variable palette in the design guidelines
* [Visual design](/docs/connectors/building/mcp-apps/design-guidelines#visual-design): usage guidance for color, typography, and spacing in the design guidelines
* [Supersede older widget instances](/docs/connectors/building/mcp-apps/instance-supersession): keep only the newest copy of your widget active in a conversation
* [SDK API reference](https://modelcontextprotocol.github.io/ext-apps/api/index.html): `App`, `McpUiHostContext`, and `McpUiResourceMeta`