# Troubleshoot MCP Apps
Source: https://claude.com/docs/connectors/building/mcp-apps/troubleshooting

Debug MCP Apps in Claude with developer tools on desktop and iOS, and fix invisible apps, large tool results, iOS-only request failures, and ui.domain errors.

When an MCP App doesn't render or load correctly in Claude, the tool call usually still appears in the conversation. This page is for developers debugging their own MCP App. [Open the developer tools](#open-developer-tools) in Claude Desktop or on iOS to inspect the app's iframe, then match what you see against the [common problems](#fix-common-problems).

## Open developer tools

Claude Desktop and the Claude iOS app both let you inspect a running MCP App with browser developer tools.

### Claude Desktop

To inspect your MCP App with Claude Desktop's Developer Tools:

**1. Enable Developer Mode**

Open **Help > Troubleshooting** and click **Enable Developer Mode**. A new **Developer** menu appears in the menu bar.

**2. Open Developer Tools**

Press `Cmd+Option+I` on Mac or `Ctrl+Shift+I` on Windows.

**3. Find your app's iframe**

Inspect the tool call element and look for an iframe nested inside another iframe. Your app is loaded as the content of the inner iframe.
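If the frames are hard to spot in the element tree, a console snippet can list them with their sizes. This is a minimal sketch using standard DOM APIs; `listIframes` is a hypothetical helper, not part of Claude or the SDK.

```javascript
// Hypothetical helper: list every iframe reachable from `doc`, with nesting depth and size
function listIframes(doc, depth = 0) {
  const rows = [];
  for (const frame of doc.querySelectorAll("iframe")) {
    const { width, height } = frame.getBoundingClientRect();
    // contentDocument is null when the frame is cross-origin
    const inner = frame.contentDocument;
    rows.push({ depth, src: frame.src, width, height, readable: inner !== null });
    if (inner) {
      rows.push(...listIframes(inner, depth + 1));
    }
  }
  return rows;
}
```

Run `console.table(listIframes(document))` in the console. A row with `readable: false` is a frame the snippet can't look inside, so switch the console's context to that frame and run the snippet again there.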

> [!TIP]
>
> From the **Developer** menu, select **Reload MCP Configuration** after editing your `claude_desktop_config.json` to apply changes without restarting.

### iOS

On iOS, the Claude app renders your MCP App inside a `WKWebView`. You can inspect it from a connected Mac using Safari's Web Inspector. Follow Apple's guide to [inspecting iOS](https://developer.apple.com/documentation/safari-developer-tools/inspecting-ios) for setup. Once connected, the Claude web view appears under your device in Safari's **Develop** menu, and you can use the console, network panel, and element inspector as you would on desktop.

## Fix common problems

Each section below covers a common reason an MCP App doesn't render or load correctly in Claude, with its cause and fix.

### Tool call appears but the app is invisible

An invisible app under a visible tool call is the most common issue when developing MCP Apps. The cause is usually a missing `app.connect()` call or an iframe with zero height.

#### Missing `app.connect()` call

Your app must call [`app.connect()`](https://modelcontextprotocol.github.io/ext-apps/api/classes/app.App.html#connect) in vanilla JS or [`useApp()`](https://modelcontextprotocol.github.io/ext-apps/api/functions/_modelcontextprotocol_ext-apps_react.useApp.html) in React to establish communication with Claude Desktop. Register your handlers before connecting:

```javascript Vanilla JS
import { App } from "@modelcontextprotocol/ext-apps";

const app = new App({ name: "My App", version: "1.0.0" });

// Register handlers before connecting
app.ontoolresult = (result) => {
  // Handle tool results
};

await app.connect();
```

```javascript React theme={null}
import { useApp } from "@modelcontextprotocol/ext-apps/react";

function MyComponent() {
  // The useApp hook handles connection automatically
  const { app } = useApp({
    appInfo: { name: "My App", version: "1.0.0" },
    capabilities: {},
    onAppCreated: (app) => {
      app.ontoolresult = (result) => {
        // Handle tool results
      };
    }
  });
}
```

> [!WARNING]
>
> Event handlers like `app.ontoolinput` and `app.ontoolresult` aren't invoked until the app is connected.
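A connection that never completes can look the same as a missing `app.connect()` call. One way to tell them apart is to race the call against a timer so a stall shows up in the console. This is a minimal sketch: `connectWithTimeout` and the 5-second default are assumptions for illustration, not part of the SDK.

```javascript
// Hypothetical helper: resolve when app.connect() does, or reject after timeoutMs.
// The 5000 ms default is an arbitrary choice.
function connectWithTimeout(app, timeoutMs = 5000) {
  let timer;
  const timeout = new Promise((_, reject) => {
    timer = setTimeout(
      () => reject(new Error(`app.connect() did not finish within ${timeoutMs} ms`)),
      timeoutMs
    );
  });
  // Clear the timer whichever promise settles first
  return Promise.race([app.connect(), timeout]).finally(() => clearTimeout(timer));
}
```

While debugging, replace `await app.connect()` with `await connectWithTimeout(app)` and watch the console for the error. The timeout only reports the stall; it doesn't cancel the underlying connection attempt.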

#### Iframe has zero height

Your app needs a non-zero height to be visible. A zero height can occur if:

* Your app's container has no content yet
* You called `sendSizeChanged({ width, height: 0 })`

Check that your root element has explicit dimensions or content that gives it height.
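If you report the size yourself, you can guard against both causes by measuring the root element and never sending a height of zero. This sketch assumes `sendSizeChanged` is called on your `app` instance; `reportSize` and the 100-pixel floor are hypothetical.

```javascript
// Assumption: an arbitrary minimum height that keeps the app visible
const MIN_HEIGHT_PX = 100;

// Hypothetical helper: measure `root` and report a size with a non-zero height
function reportSize(app, root) {
  const rect = root.getBoundingClientRect();
  if (rect.height === 0) {
    console.warn("Root element has zero height; it may have no content yet");
  }
  const size = {
    width: Math.ceil(rect.width),
    height: Math.max(Math.ceil(rect.height), MIN_HEIGHT_PX),
  };
  // Assumption: sendSizeChanged is a method on the connected app
  app.sendSizeChanged(size);
  return size;
}
```

The floor keeps the frame visible, and the warning still tells you when the container was empty at measurement time.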

#### App stays invisible with no cause found

If your server runs locally (for example, through `claude_desktop_config.json`) and can also serve [Streamable HTTP](/docs/connectors/building/index#choose-where-the-server-runs), connect it as a custom connector too, so you can check whether the problem is specific to one connection type. [Test a local server](/docs/connectors/building/testing#test-a-local-server) covers exposing your server through a tunnel, and [Add a connector by URL](/docs/connectors/custom/add-unlisted#add-a-connector-by-url) has the steps for each plan. On Team and Enterprise plans, an Owner adds the connector for the organization. Then turn the connector on in a chat and compare the same tool call on both connections.

> [!WARNING]
>
> If the server has no sign-in, anyone who can reach the tunnel's URL can call its tools. Shut the tunnel down as soon as you finish.

[Send feedback](/docs/connectors/building/mcp-apps/getting-started#send-feedback-on-mcp-apps) with what you tried and what you saw.

### App doesn't render when tool results are large

When a tool result exceeds approximately 150,000 characters and Claude's code execution sandbox is active, Claude writes the result to the sandbox filesystem instead of passing it inline to the conversation. Your app receives a pointer to the stored file rather than the structured content it needs, so it has no data to render.

> [!NOTE]
>
> This \~150,000-character threshold is specific to claude.ai and Claude Desktop. Claude Code uses a separate 25,000-token default limit, configurable through `MAX_MCP_OUTPUT_TOKENS`.
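To check whether your results come close to the threshold, measure them on the server before returning them. This sketch uses the length of the JSON-serialized result as a rough size estimate; `checkResultSize` and the 120,000-character budget are hypothetical.

```javascript
// Assumption: a budget set below the approximate 150,000-character threshold for headroom
const RESULT_BUDGET_CHARS = 120000;

// Hypothetical helper: estimate a tool result's size from its JSON length
function checkResultSize(result) {
  const chars = JSON.stringify(result).length;
  const withinBudget = chars <= RESULT_BUDGET_CHARS;
  if (!withinBudget) {
    // console.error writes to stderr, which keeps stdout free for a stdio transport
    console.error(`Tool result is ${chars} characters; the app may not receive it inline`);
  }
  return { chars, withinBudget };
}
```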

To stay under the threshold, keep initial tool result payloads lean:

* **Paginate large results**: return a summary or the first page of data, and let the user request more through follow-up interactions
* **Fetch details on demand**: use app-initiated tool calls to load more data as the user explores, rather than returning everything up front
* **Defer heavy content**: if your data includes large blobs such as full document text, base64-encoded images, or extensive logs, return identifiers or previews in the initial result and provide a separate tool to retrieve the full content when needed
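These techniques can be combined in a pair of tool handlers: one returns a page of previews, and the other returns a single full record. This is a minimal sketch of the handler logic only. The function names, the `{ id, title, text }` record shape, and the page and preview sizes are all assumptions.

```javascript
// Assumptions: arbitrary sizes; tune them to your data
const PAGE_SIZE = 20;
const PREVIEW_CHARS = 200;

// Hypothetical list tool: return one page of identifiers and short previews
function listDocuments(documents, offset = 0) {
  const page = documents.slice(offset, offset + PAGE_SIZE);
  const next = offset + page.length;
  return {
    total: documents.length,
    items: page.map(({ id, title, text }) => ({
      id,
      title,
      preview: text.slice(0, PREVIEW_CHARS),
    })),
    // null tells the app there are no more pages
    nextOffset: next < documents.length ? next : null,
  };
}

// Hypothetical detail tool: the app calls this when the user opens one item
function getDocument(documents, id) {
  return documents.find((doc) => doc.id === id) ?? null;
}
```

The initial result stays small regardless of how many documents exist or how long their text is. The app passes `nextOffset` back to load the next page.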

### Assets or API requests fail only on iOS

If your app loads on desktop and web but fails to fetch scripts, images, or API data on iOS, check whether your server, CDN, or WAF is gating access on the `Referer` header.

WebKit on iOS, in both Safari and the Claude iOS app, omits the `Referer` header on cross-origin subresource requests as part of its tracking prevention, per WebKit bugs [206521](https://bugs.webkit.org/show_bug.cgi?id=206521) and [179053](https://bugs.webkit.org/show_bug.cgi?id=179053#c8). A server that requires a `Referer` to allow the request rejects iOS traffic even though the same app works elsewhere.
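You can test for this without an iOS device by requesting the same URL with and without a `Referer`. This Node.js sketch only approximates browser traffic: the helper names are hypothetical, and it assumes other browsers send your app's origin as the `Referer`.

```javascript
const http = require("node:http");
const https = require("node:https");

// Hypothetical helper: send a GET request and resolve with its status code
function getStatus(url, headers) {
  const client = url.startsWith("https:") ? https : http;
  return new Promise((resolve, reject) => {
    client
      .get(url, { headers }, (res) => {
        res.resume(); // discard the body
        resolve(res.statusCode);
      })
      .on("error", reject);
  });
}

// Hypothetical helper: compare a request with a Referer to one without it
async function compareReferer(url, appOrigin) {
  // Assumption: the Referer is the app's origin followed by a slash
  const withReferer = await getStatus(url, { Origin: appOrigin, Referer: `${appOrigin}/` });
  const withoutReferer = await getStatus(url, { Origin: appOrigin });
  return { withReferer, withoutReferer };
}
```

Call `compareReferer` with the failing asset URL and your app's origin. If only the request without `Referer` is rejected, something in front of the asset is likely gating on that header.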

To fix the iOS failures, allowlist on the `Origin` header instead of `Referer`, because WebKit does send `Origin`. Requests from your app carry an `Origin` under `claudemcpcontent.com`. Configure your infrastructure to allow requests whose `Origin` matches `*.claudemcpcontent.com` and to return a corresponding `Access-Control-Allow-Origin` header.

That pattern also matches the MCP Apps of other connectors, so those apps can read the responses too. Don't return `Access-Control-Allow-Credentials`, and use the pattern only for:

* Public files
* An API that returns `Cache-Control: no-store` and requires a token, which your app adds to each request
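The origin check might look like the following on a Node.js server. This is a minimal sketch: the function names are hypothetical, and it assumes the app origin uses HTTPS and the token travels in an `Authorization` header.

```javascript
// Hypothetical helper: accept only HTTPS subdomains of claudemcpcontent.com
function isClaudeAppOrigin(origin) {
  try {
    const url = new URL(origin);
    // The leading dot rejects look-alike hosts such as evilclaudemcpcontent.com
    return url.protocol === "https:" && url.hostname.endsWith(".claudemcpcontent.com");
  } catch {
    return false; // missing, "null", or malformed Origin
  }
}

// Hypothetical helper: build response headers, never including Allow-Credentials
function corsHeaders(origin, { isApi = false } = {}) {
  // Vary keeps caches from serving one origin's CORS header to another origin
  const headers = { Vary: "Origin" };
  if (isApi) {
    headers["Cache-Control"] = "no-store";
  }
  if (!isClaudeAppOrigin(origin)) {
    return headers;
  }
  headers["Access-Control-Allow-Origin"] = origin;
  if (isApi) {
    // Assumption: the app sends its token in the Authorization header
    headers["Access-Control-Allow-Headers"] = "Authorization";
  }
  return headers;
}
```

These headers only control which pages can read a response. Your API still has to verify the token on every request, and it has to answer the browser's `OPTIONS` preflight, which a cross-origin `Authorization` header triggers.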

> [!NOTE]
>
> The missing `Referer` header affects requests your app makes directly from the user's device, such as loading bundles and images or calling your own API from client-side code. MCP tool calls are proxied through Claude's backend and egress from Anthropic's published IP ranges, not the user's device.

### `ui.domain` validation fails

Setting [`_meta.ui.domain`](https://modelcontextprotocol.github.io/ext-apps/api/interfaces/app.McpUiResourceMeta.html#domain) on your resource lets conversations share one sandbox origin, which you need if your app runs its own OAuth flow. Claude validates the value against your connector URL. If validation fails on the web or in Claude Desktop, Claude shows an error instead of rendering the app.

The value must be exactly `{hash}.claudemcpcontent.com`, where `{hash}` is the first 32 hexadecimal characters of the SHA-256 digest of your full connector URL. Compute it by running this command with your own URL:

```shell
node -e 'const yourServerUrl = "https://example.com/mcp"; console.log(require("crypto").createHash("sha256").update(yourServerUrl).digest("hex").slice(0,32) + ".claudemcpcontent.com")'
```

A mismatch usually has one of these causes:

* **The URL you hashed differs from the URL Claude connects to**: the hash covers the full URL string including scheme, path, and any trailing slash, so `https://example.com/mcp` and `https://example.com/mcp/` produce different values. Hash the exact URL configured for the connector in Claude
* **The connector is a local stdio server**: local connectors have no URL to hash, so `ui.domain` isn't available for them. Remove the field, or deploy the server as a remote connector to use `ui.domain`
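To rule out a trailing-slash mismatch quickly, compare the value you set against the hash of both forms of the URL. This sketch applies the same hashing rule as the command in this section; the function names and return strings are hypothetical.

```javascript
const { createHash } = require("node:crypto");

// First 32 hex characters of the SHA-256 digest of the full URL, plus the suffix
function uiDomainFor(connectorUrl) {
  const hash = createHash("sha256").update(connectorUrl).digest("hex").slice(0, 32);
  return `${hash}.claudemcpcontent.com`;
}

// Hypothetical helper: explain how a configured ui.domain relates to the connector URL
function diagnoseUiDomain(configured, connectorUrl) {
  if (configured === uiDomainFor(connectorUrl)) {
    return "match";
  }
  // Try the same URL with the trailing slash removed or added
  const toggled = connectorUrl.endsWith("/") ? connectorUrl.slice(0, -1) : `${connectorUrl}/`;
  if (configured === uiDomainFor(toggled)) {
    return "trailing slash differs";
  }
  return "hashed a different URL";
}
```

Pass the `ui.domain` value from your resource and the URL exactly as it's configured in Claude. If the result is `"hashed a different URL"`, compare the scheme, host, and path character by character.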

## Next steps

* [Debug an embedded site that fails to load](/docs/connectors/building/mcp-apps/embedded-sites#debug-an-embedded-site-that-fails-to-load): match the console message to its cause
* [Troubleshoot app tools](/docs/connectors/building/mcp-apps/app-tools#troubleshoot-app-tools): fix tools that Claude doesn't find or can't run
* [Set `ui.domain` for Claude](/docs/connectors/building/mcp-apps/getting-started#set-ui-domain-for-claude): compute the sandbox origin Claude expects for your app
* [Design guidelines](/docs/connectors/building/mcp-apps/design-guidelines#mobile-guidelines): mobile layout, safe areas, and sizing rules that prevent clipped or invisible content
* [Get started with MCP Apps](/docs/connectors/building/mcp-apps/getting-started#build-your-own-mcp-app): SDK quickstart, examples, and agent skills